<project_specification>
  <project_name>Canopy - Full-Featured Project Management Application</project_name>

  <overview>
    Build a fully functional Jira-like project management application with issues, sprints, Kanban boards, epics,
    dashboards, and JQL-like filtering. The application uses a serverless full-stack architecture with a React
    frontend, AWS Lambda backend, API Gateway, and DynamoDB for persistence.

    Canopy helps teams manage software projects with agile methodologies. Users can create projects, manage
    backlogs, plan sprints, track issues on Kanban boards, and visualize progress through dashboards and reports.
    The interface should feel professional and polished, with a distinctive forest-inspired color palette that
    avoids typical AI-generated aesthetics.

    ARCHITECTURE: This is a full-stack serverless application structured as a monorepo:
    - Shared: Zod schemas defining the API contract (source of truth for types)
    - Frontend: React SPA deployed to S3 + CloudFront
    - Backend: Lambda handlers behind API Gateway (HTTP API)
    - Database: DynamoDB with single-table design
    - Infrastructure: AWS CDK stack defining all resources
    The frontend reads the VITE_API_URL env var to reach the API. Both frontend and backend
    import types from the shared/ package, so contract mismatches surface as compile-time errors.
  </overview>

  <technology_stack>
    <frontend_application>
      <framework>React 18 for component-based UI development</framework>
      <build_tool>Vite 6 for fast dev server and optimized static builds</build_tool>
      <styling>Tailwind CSS v4 for utility-first styling (using @tailwindcss/vite plugin)</styling>
      <routing>React Router v7 for client-side navigation</routing>
      <state_management>React Context + useReducer for complex state, React Query for server state</state_management>
    </frontend_application>
    <data_layer>
      <database>Amazon DynamoDB for structured data persistence (single-table design)</database>
      <api>AWS Lambda + API Gateway (HTTP API) for RESTful backend</api>
      <api_client>fetch-based API client with React Query for caching and optimistic updates</api_client>
      <search>Server-side DynamoDB query + GSI for filtering; client-side MiniSearch for instant search UX</search>
      <shared_contract>Zod schemas in shared/ package — single source of truth for request/response types</shared_contract>
      <note>Frontend uses VITE_API_URL env var to reach the API. Both frontend and backend import types from shared/.</note>
    </data_layer>
    <build_output>
      <frontend_build>npm run build in frontend/ produces dist/ folder</frontend_build>
      <backend_build>esbuild bundles Lambda handlers (handled by CDK)</backend_build>
      <infrastructure_build>cdk synth produces CloudFormation template</infrastructure_build>
      <note>Deployment is handled via CI/CD: GitHub Actions runs cdk deploy, then syncs the frontend build to S3</note>
    </build_output>
    <libraries>
      <dnd>@dnd-kit/core v6.3.1 + @dnd-kit/sortable for drag-and-drop Kanban boards</dnd>
      <charts>Recharts v3.5 for dashboard visualizations (burndown, velocity, pie charts)</charts>
      <dates>date-fns v4 for date handling and formatting</dates>
      <icons>Lucide React for consistent iconography</icons>
      <ids>uuid v11 for generating unique identifiers</ids>
      <markdown>React Markdown for rich text descriptions</markdown>
    </libraries>
  </technology_stack>

  <infrastructure>
    <cdk_stack>
      The application infrastructure is defined as an AWS CDK TypeScript stack.
      The agent MUST write this stack as part of the generated code.

      Required resources:
      - DynamoDB table (single-table design with GSIs for access patterns)
      - Lambda function (Node.js 20, bundled with esbuild)
      - API Gateway HTTP API (with CORS configured for the frontend origin)
      - S3 bucket for frontend static assets
      - CloudFront distribution for frontend (with SPA routing)
      - IAM roles with least-privilege policies

      Stack outputs (CfnOutput):
      - ApiUrl: The API Gateway endpoint URL
      - FrontendBucketName: S3 bucket for frontend
      - DistributionId: CloudFront distribution ID
      - DistributionDomain: CloudFront domain name
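
      A minimal sketch of how these resources and outputs could be wired together, assuming a recent
      aws-cdk-lib v2 (one that includes `S3BucketOrigin`). The class name, construct IDs, GSI attribute
      names, memory size, and timeout are assumptions, not requirements of this spec.

      ```typescript
      // Sketch only: names and sizing below are illustrative assumptions.
      import * as path from 'path';
      import { CfnOutput, Duration, Stack, StackProps } from 'aws-cdk-lib';
      import * as apigw from 'aws-cdk-lib/aws-apigatewayv2';
      import { HttpLambdaIntegration } from 'aws-cdk-lib/aws-apigatewayv2-integrations';
      import * as cloudfront from 'aws-cdk-lib/aws-cloudfront';
      import * as origins from 'aws-cdk-lib/aws-cloudfront-origins';
      import * as dynamodb from 'aws-cdk-lib/aws-dynamodb';
      import * as lambda from 'aws-cdk-lib/aws-lambda';
      import { NodejsFunction } from 'aws-cdk-lib/aws-lambda-nodejs';
      import * as s3 from 'aws-cdk-lib/aws-s3';
      import { Construct } from 'constructs';

      export class CanopyStack extends Stack {
        constructor(scope: Construct, id: string, props?: StackProps) {
          super(scope, id, props);
          const { STRING, NUMBER } = dynamodb.AttributeType;

          const table = new dynamodb.Table(this, 'Table', {
            partitionKey: { name: 'PK', type: STRING },
            sortKey: { name: 'SK', type: STRING },
            billingMode: dynamodb.BillingMode.PAY_PER_REQUEST,
          });
          // GSI1 and GSI2 sort on strings; GSI3 sorts on the numeric sortOrder.
          [STRING, STRING, NUMBER].forEach((sortType, i) =>
            table.addGlobalSecondaryIndex({
              indexName: `GSI${i + 1}`,
              partitionKey: { name: `GSI${i + 1}PK`, type: STRING },
              sortKey: { name: `GSI${i + 1}SK`, type: sortType },
            }),
          );

          const handler = new NodejsFunction(this, 'ApiHandler', {
            entry: path.join(__dirname, '../../backend/src/index.ts'), // Lambda entry point (router)
            runtime: lambda.Runtime.NODEJS_20_X,
            memorySize: 512,
            timeout: Duration.seconds(10),
            environment: { TABLE_NAME: table.tableName },
          });
          table.grantReadWriteData(handler); // scoped to this table and its indexes

          const bucket = new s3.Bucket(this, 'Frontend', {
            blockPublicAccess: s3.BlockPublicAccess.BLOCK_ALL,
          });
          const distribution = new cloudfront.Distribution(this, 'Distribution', {
            defaultRootObject: 'index.html',
            defaultBehavior: {
              origin: origins.S3BucketOrigin.withOriginAccessControl(bucket),
              viewerProtocolPolicy: cloudfront.ViewerProtocolPolicy.REDIRECT_TO_HTTPS,
            },
            // SPA routing: serve index.html for paths that are not objects in the bucket.
            errorResponses: [403, 404].map((httpStatus) => ({
              httpStatus,
              responseHttpStatus: 200,
              responsePagePath: '/index.html',
            })),
          });

          const api = new apigw.HttpApi(this, 'Api', {
            corsPreflight: {
              allowOrigins: [`https://${distribution.distributionDomainName}`],
              allowMethods: [apigw.CorsHttpMethod.ANY],
              allowHeaders: ['content-type'],
            },
          });
          api.addRoutes({
            path: '/{proxy+}',
            methods: [apigw.HttpMethod.GET, apigw.HttpMethod.POST, apigw.HttpMethod.PUT, apigw.HttpMethod.DELETE],
            integration: new HttpLambdaIntegration('ApiIntegration', handler),
          });

          new CfnOutput(this, 'ApiUrl', { value: api.apiEndpoint });
          new CfnOutput(this, 'FrontendBucketName', { value: bucket.bucketName });
          new CfnOutput(this, 'DistributionId', { value: distribution.distributionId });
          new CfnOutput(this, 'DistributionDomain', { value: distribution.distributionDomainName });
        }
      }
      ```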
    </cdk_stack>

    <cdk_testing>
      Infrastructure tests are REQUIRED. Write in the infrastructure/test/ directory.

      Test types:
      1. Snapshot test: `cdk synth` output matches known-good template
      2. Assertion tests: Verify specific resource properties
         - DynamoDB table has correct key schema and GSIs
         - Lambda has correct runtime, memory, timeout settings
         - API Gateway has CORS configured correctly
         - IAM roles follow least-privilege
      3. Run tests with: `cd infrastructure && npm test`
      4. Validate synthesis with: `cd infrastructure && npx cdk synth`
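
      The snapshot and assertion tests above could look like this sketch, assuming Jest as the runner.
      The `CanopyStack` class, its import path, and the `PK`/`SK`/`GSI1` names are assumptions and should
      be adjusted to match the stack as written.

      ```typescript
      // Sketch only: CanopyStack and its path are hypothetical.
      import { App } from 'aws-cdk-lib';
      import { Match, Template } from 'aws-cdk-lib/assertions';
      import { CanopyStack } from '../lib/canopy-stack';

      const template = Template.fromStack(new CanopyStack(new App(), 'TestStack'));

      test('synthesized template matches the snapshot', () => {
        expect(template.toJSON()).toMatchSnapshot();
      });

      test('table has the composite key and GSI1', () => {
        template.hasResourceProperties('AWS::DynamoDB::Table', {
          KeySchema: [
            { AttributeName: 'PK', KeyType: 'HASH' },
            { AttributeName: 'SK', KeyType: 'RANGE' },
          ],
          GlobalSecondaryIndexes: Match.arrayWith([Match.objectLike({ IndexName: 'GSI1' })]),
        });
      });

      test('Lambda runs on Node.js 20', () => {
        template.hasResourceProperties('AWS::Lambda::Function', { Runtime: 'nodejs20.x' });
      });

      test('HTTP API declares allowed CORS origins', () => {
        template.hasResourceProperties('AWS::ApiGatewayV2::Api', {
          ProtocolType: 'HTTP',
          CorsConfiguration: Match.objectLike({ AllowOrigins: Match.anyValue() }),
        });
      });
      ```

      The template contains the Lambda asset hash, so the snapshot changes whenever the bundled handler code changes.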
    </cdk_testing>

    <dynamodb_design>
      Single-table design with composite keys:
      - PK: PROJ#{projectId} | ISSUE#{issueId} | SPRINT#{sprintId} | USER#{userId}
      - SK: METADATA | ISSUE#{issueId} | COMMENT#{commentId} | ACTIVITY#{timestamp}

      Global Secondary Indexes:
      - GSI1: For queries by project + status (PK=projectId, SK=status#sortOrder)
      - GSI2: For queries by assignee (PK=assigneeId, SK=updatedAt)
      - GSI3: For queries by sprint (PK=sprintId, SK=sortOrder)
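
      A minimal sketch of how an issue item could populate these keys. The `GSI1PK`..`GSI3SK` attribute
      names, the padding width, and storing the issue under `ISSUE#{issueId}` / `METADATA` are assumptions.
      The GSI1 sort key is a string, so sortOrder is zero-padded; otherwise "10" would sort before "9".

      ```typescript
      // Sketch only: GSI attribute names and padding width are assumptions.
      interface IssueKeyInput {
        id: string;
        projectId: string;
        status: string;
        sortOrder: number; // assumed non-negative and below 10^10
        updatedAt: string; // ISO 8601
        assigneeId?: string;
        sprintId?: string;
      }

      // Fixed width (10 integer digits, 6 decimals) so string order matches numeric order.
      function padSortOrder(sortOrder: number): string {
        return sortOrder.toFixed(6).padStart(17, '0');
      }

      function issueItemKeys(issue: IssueKeyInput): Record<string, string | number> {
        const keys: Record<string, string | number> = {
          PK: `ISSUE#${issue.id}`,
          SK: 'METADATA',
          GSI1PK: issue.projectId,
          GSI1SK: `${issue.status}#${padSortOrder(issue.sortOrder)}`,
        };
        // Omitting the key attributes keeps unassigned issues out of GSI2.
        if (issue.assigneeId) {
          keys.GSI2PK = issue.assigneeId;
          keys.GSI2SK = issue.updatedAt;
        }
        // Likewise, backlog issues (no sprint) stay out of GSI3.
        if (issue.sprintId) {
          keys.GSI3PK = issue.sprintId;
          keys.GSI3SK = issue.sortOrder;
        }
        return keys;
      }
      ```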
    </dynamodb_design>
  </infrastructure>

  <api_contract>
    The API contract lives in the shared/ package and is the SINGLE SOURCE OF TRUTH for
    request/response types. Both frontend and backend import from shared/, so a contract
    mismatch fails type checking instead of surfacing at runtime.

    Base URL: Provided via VITE_API_URL environment variable at build time.
    All endpoints return JSON. Errors use standard HTTP status codes.
    CORS: Allow origin from CloudFront domain.
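
    A minimal sketch of how the API client could combine the base URL with a route path such as
    `/projects/:id/issues`. The `buildUrl` helper and its parameters are hypothetical.

    ```typescript
    // Sketch only: buildUrl is a hypothetical helper, not part of the contract.
    type QueryParams = Record<string, string | number | undefined>;

    function buildUrl(
      baseUrl: string,
      path: string,
      params: Record<string, string> = {},
      query: QueryParams = {},
    ): string {
      // Replace each :name segment, failing loudly when a value is missing.
      const resolved = path.replace(/:(\w+)/g, (_match, key: string) => {
        const value = params[key];
        if (value === undefined) throw new Error(`Missing path parameter: ${key}`);
        return encodeURIComponent(value);
      });
      // Skip undefined query values so schema defaults apply on the server.
      const pairs = Object.entries(query)
        .filter(([, value]) => value !== undefined)
        .map(([key, value]) => `${encodeURIComponent(key)}=${encodeURIComponent(String(value))}`);
      const search = pairs.length > 0 ? `?${pairs.join('&')}` : '';
      return `${baseUrl.replace(/\/+$/, '')}${resolved}${search}`;
    }
    ```

    In the Vite frontend, `baseUrl` would come from `import.meta.env.VITE_API_URL`.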

    <shared_directory_structure>
      ```
      shared/
      ├── package.json              # { "name": "@canopy/shared", "main": "src/index.ts" }
      ├── tsconfig.json
      └── src/
          ├── schemas/
          │   ├── common.ts         # Shared enums, pagination, error responses
          │   ├── project.ts        # Project CRUD schemas
          │   ├── issue.ts          # Issue CRUD schemas
          │   ├── sprint.ts         # Sprint CRUD schemas
          │   ├── board.ts          # Board schemas
          │   ├── comment.ts        # Comment schemas
          │   ├── search.ts         # Search schemas
          │   └── index.ts          # Re-exports all schemas
          ├── types.ts              # z.infer<> types — NEVER manually written
          ├── endpoints.ts          # Route map: method, path, request/response schemas
          └── index.ts              # Re-exports everything
      ```
    </shared_directory_structure>

    <schema_definitions>
      Write these EXACT schemas in shared/src/schemas/. The agent must produce these files
      as the first coding step (Phase 1).

      ```typescript
      // shared/src/schemas/common.ts
      import { z } from 'zod';

      export const IssueType = z.enum(['Epic', 'Story', 'Bug', 'Task', 'Sub-task']);
      export const Priority = z.enum(['Highest', 'High', 'Medium', 'Low', 'Lowest']);
      export const SprintStatus = z.enum(['future', 'active', 'completed']);
      export const StatusCategory = z.enum(['todo', 'in_progress', 'done']);
      export const UserRole = z.enum(['admin', 'member', 'viewer']);

      export const PaginationSchema = z.object({
        page: z.number().int().min(1).default(1),
        limit: z.number().int().min(1).max(100).default(50),
        sortBy: z.string().optional(),
        sortOrder: z.enum(['asc', 'desc']).default('desc'),
      });

      export const PaginatedResponseSchema = <T extends z.ZodTypeAny>(itemSchema: T) =>
        z.object({
          items: z.array(itemSchema),
          total: z.number(),
          page: z.number(),
          limit: z.number(),
          hasMore: z.boolean(),
        });

      export const ErrorResponseSchema = z.object({
        error: z.object({
          code: z.string(),
          message: z.string(),
          details: z.record(z.unknown()).optional(),
        }),
      });

      export const TimestampFields = z.object({
        createdAt: z.string().datetime(),
        updatedAt: z.string().datetime(),
      });
      ```
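
      A minimal sketch of how `page` and `limit` map onto the PaginatedResponseSchema fields, assuming the
      full result set is already in memory. The `paginate` helper is hypothetical, and the interface is
      inlined only to keep the example self-contained; real code should use the shared schemas.

      ```typescript
      // Sketch only: paginate is a hypothetical helper; Paginated mirrors PaginatedResponseSchema.
      interface Paginated<T> {
        items: T[];
        total: number;
        page: number;
        limit: number;
        hasMore: boolean;
      }

      function paginate<T>(all: T[], page = 1, limit = 50): Paginated<T> {
        const start = (page - 1) * limit; // pages are 1-indexed
        const items = all.slice(start, start + limit);
        return { items, total: all.length, page, limit, hasMore: start + items.length < all.length };
      }
      ```

      DynamoDB pages with a cursor (`LastEvaluatedKey`) rather than an offset, so serving page N this way
      means reading every earlier item first.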

      ```typescript
      // shared/src/schemas/project.ts
      import { z } from 'zod';
      import { TimestampFields } from './common';

      export const CreateProjectSchema = z.object({
        name: z.string().min(1).max(100),
        key: z.string().min(2).max(10).regex(/^[A-Z]+$/, 'Must be uppercase letters'),
        description: z.string().optional(),
        leadUserId: z.string().uuid().optional(),
        defaultAssigneeId: z.string().uuid().optional(),
        color: z.string().regex(/^#[0-9A-Fa-f]{6}$/).optional(),
        icon: z.string().optional(),
      });

      export const UpdateProjectSchema = CreateProjectSchema.partial();

      export const ProjectSchema = CreateProjectSchema.extend({
        id: z.string().uuid(),
        issueCounter: z.number().int().default(0),
        isArchived: z.boolean().default(false),
        settings: z.record(z.unknown()).default({}),
      }).merge(TimestampFields);
      ```

      ```typescript
      // shared/src/schemas/issue.ts
      import { z } from 'zod';
      import { IssueType, Priority, TimestampFields } from './common';

      export const CreateIssueSchema = z.object({
        projectId: z.string().uuid(),
        type: IssueType,
        summary: z.string().min(1).max(255),
        description: z.string().optional(),
        priority: Priority.default('Medium'),
        assigneeId: z.string().uuid().optional(),
        epicId: z.string().uuid().optional(),
        parentId: z.string().uuid().optional(),
        sprintId: z.string().uuid().optional(),
        storyPoints: z.number().min(0.5).max(100).optional(),
        labels: z.array(z.string()).default([]),
        components: z.array(z.string()).default([]),
        dueDate: z.string().datetime().optional(),
        timeEstimate: z.number().int().min(0).optional(),
      });

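      // NOTE: Zod 4 applies .default() inside optional fields, so an omitted priority, labels, or
      // components is filled with its default here; Zod 3 leaves omitted fields undefined.
      export const UpdateIssueSchema = CreateIssueSchema.partial().extend({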
        status: z.string().optional(),
        sortOrder: z.number().optional(),
        resolvedAt: z.string().datetime().optional(),
        timeSpent: z.number().int().min(0).optional(),
      });

      export const IssueSchema = CreateIssueSchema.extend({
        id: z.string().uuid(),
        key: z.string(), // e.g. "CAN-123"
        status: z.string().default('todo'),
        reporterId: z.string().uuid(),
        sortOrder: z.number().default(0),
        resolvedAt: z.string().datetime().optional(),
        timeSpent: z.number().int().default(0),
      }).merge(TimestampFields);

      export const BulkUpdateIssuesSchema = z.object({
        issueIds: z.array(z.string().uuid()).min(1),
        update: UpdateIssueSchema,
      });
      ```

      ```typescript
      // shared/src/schemas/sprint.ts
      import { z } from 'zod';
      import { SprintStatus, TimestampFields } from './common';

      export const CreateSprintSchema = z.object({
        projectId: z.string().uuid(),
        name: z.string().min(1).max(100),
        goal: z.string().optional(),
        startDate: z.string().datetime().optional(),
        endDate: z.string().datetime().optional(),
      });

      export const UpdateSprintSchema = CreateSprintSchema.partial().extend({
        status: SprintStatus.optional(),
      });

      export const SprintSchema = CreateSprintSchema.extend({
        id: z.string().uuid(),
        status: SprintStatus.default('future'),
        completedAt: z.string().datetime().optional(),
        velocity: z.number().default(0),
      }).merge(TimestampFields);
      ```

      ```typescript
      // shared/src/schemas/board.ts
      import { z } from 'zod';
      import { StatusCategory, TimestampFields } from './common';

      export const BoardColumnSchema = z.object({
        id: z.string().uuid(),
        name: z.string().min(1),
        statusCategory: StatusCategory,
        sortOrder: z.number(),
        wipLimit: z.number().int().min(0).optional(),
        color: z.string().optional(),
      });

      export const BoardSchema = z.object({
        id: z.string().uuid(),
        projectId: z.string().uuid(),
        name: z.string().default('Board'),
        columns: z.array(BoardColumnSchema),
        filterQuery: z.string().optional(),
        swimlaneBy: z.enum(['none', 'assignee', 'epic', 'priority']).default('none'),
      }).merge(TimestampFields);

      export const UpdateBoardSchema = z.object({
        name: z.string().optional(),
        columns: z.array(BoardColumnSchema).optional(),
        filterQuery: z.string().optional(),
        swimlaneBy: z.enum(['none', 'assignee', 'epic', 'priority']).optional(),
      });
      ```

      ```typescript
      // shared/src/schemas/comment.ts
      import { z } from 'zod';
      import { TimestampFields } from './common';

      export const CreateCommentSchema = z.object({
        issueId: z.string().uuid(),
        body: z.string().min(1),
      });

      export const CommentSchema = CreateCommentSchema.extend({
        id: z.string().uuid(),
        authorId: z.string().uuid(),
        isEdited: z.boolean().default(false),
      }).merge(TimestampFields);
      ```

      ```typescript
      // shared/src/schemas/search.ts
      import { z } from 'zod';
      import { IssueSchema } from './issue';
      import { ProjectSchema } from './project';

      export const SearchQuerySchema = z.object({
        q: z.string().min(1),
        projectId: z.string().uuid().optional(),
        type: z.enum(['issues', 'projects', 'all']).default('all'),
        limit: z.number().int().min(1).max(50).default(20),
      });

      export const SearchResultSchema = z.object({
        issues: z.array(IssueSchema).default([]),
        projects: z.array(ProjectSchema).default([]),
        total: z.number(),
      });
      ```
    </schema_definitions>

    <types_file>
      ```typescript
      // shared/src/types.ts — ALL types derived from Zod schemas, NEVER manually defined
      import { z } from 'zod';
      import * as schemas from './schemas';

      // Common
      export type IssueType = z.infer<typeof schemas.IssueType>;
      export type Priority = z.infer<typeof schemas.Priority>;
      export type SprintStatus = z.infer<typeof schemas.SprintStatus>;
      export type StatusCategory = z.infer<typeof schemas.StatusCategory>;
      export type Pagination = z.infer<typeof schemas.PaginationSchema>;
      export type ErrorResponse = z.infer<typeof schemas.ErrorResponseSchema>;

      // Project
      export type CreateProject = z.infer<typeof schemas.CreateProjectSchema>;
      export type UpdateProject = z.infer<typeof schemas.UpdateProjectSchema>;
      export type Project = z.infer<typeof schemas.ProjectSchema>;

      // Issue
      export type CreateIssue = z.infer<typeof schemas.CreateIssueSchema>;
      export type UpdateIssue = z.infer<typeof schemas.UpdateIssueSchema>;
      export type Issue = z.infer<typeof schemas.IssueSchema>;
      export type BulkUpdateIssues = z.infer<typeof schemas.BulkUpdateIssuesSchema>;

      // Sprint
      export type CreateSprint = z.infer<typeof schemas.CreateSprintSchema>;
      export type UpdateSprint = z.infer<typeof schemas.UpdateSprintSchema>;
      export type Sprint = z.infer<typeof schemas.SprintSchema>;

      // Board
      export type BoardColumn = z.infer<typeof schemas.BoardColumnSchema>;
      export type Board = z.infer<typeof schemas.BoardSchema>;
      export type UpdateBoard = z.infer<typeof schemas.UpdateBoardSchema>;

      // Comment
      export type CreateComment = z.infer<typeof schemas.CreateCommentSchema>;
      export type Comment = z.infer<typeof schemas.CommentSchema>;

      // Search
      export type SearchQuery = z.infer<typeof schemas.SearchQuerySchema>;
      export type SearchResult = z.infer<typeof schemas.SearchResultSchema>;
      ```
    </types_file>

    <endpoint_route_map>
      ```typescript
      // shared/src/endpoints.ts — ties routes to request/response schemas
      import { z } from 'zod';
      import {
        CreateProjectSchema, UpdateProjectSchema, ProjectSchema,
        CreateIssueSchema, UpdateIssueSchema, IssueSchema, BulkUpdateIssuesSchema,
        CreateSprintSchema, UpdateSprintSchema, SprintSchema,
        BoardSchema, UpdateBoardSchema,
        CreateCommentSchema, CommentSchema,
        SearchQuerySchema, SearchResultSchema,
        PaginationSchema,
      } from './schemas';

      export const endpoints = {
        // Projects
        createProject:  { method: 'POST',   path: '/projects',              body: CreateProjectSchema,  response: ProjectSchema },
        listProjects:   { method: 'GET',    path: '/projects',              query: PaginationSchema,    response: z.array(ProjectSchema) },
        getProject:     { method: 'GET',    path: '/projects/:id',          response: ProjectSchema },
        updateProject:  { method: 'PUT',    path: '/projects/:id',          body: UpdateProjectSchema,  response: ProjectSchema },
        deleteProject:  { method: 'DELETE', path: '/projects/:id',          response: z.object({ success: z.boolean() }) },

        // Issues
        createIssue:    { method: 'POST',   path: '/projects/:id/issues',   body: CreateIssueSchema,    response: IssueSchema },
        listIssues:     { method: 'GET',    path: '/projects/:id/issues',   query: PaginationSchema,    response: z.array(IssueSchema) },
        getIssue:       { method: 'GET',    path: '/issues/:id',            response: IssueSchema },
        updateIssue:    { method: 'PUT',    path: '/issues/:id',            body: UpdateIssueSchema,    response: IssueSchema },
        deleteIssue:    { method: 'DELETE', path: '/issues/:id',            response: z.object({ success: z.boolean() }) },
        // Must take precedence over PUT /issues/:id, which would otherwise treat "bulk" as an id
        bulkUpdate:     { method: 'PUT',    path: '/issues/bulk',           body: BulkUpdateIssuesSchema, response: z.array(IssueSchema) },

        // Comments
        addComment:     { method: 'POST',   path: '/issues/:id/comments',   body: CreateCommentSchema,  response: CommentSchema },

        // Sprints
        createSprint:   { method: 'POST',   path: '/projects/:id/sprints',  body: CreateSprintSchema,   response: SprintSchema },
        listSprints:    { method: 'GET',    path: '/projects/:id/sprints',  response: z.array(SprintSchema) },
        updateSprint:   { method: 'PUT',    path: '/sprints/:id',           body: UpdateSprintSchema,   response: SprintSchema },

        // Boards
        getBoard:       { method: 'GET',    path: '/projects/:id/board',    response: BoardSchema },
        updateBoard:    { method: 'PUT',    path: '/boards/:id',            body: UpdateBoardSchema,    response: BoardSchema },

        // Search
        search:         { method: 'GET',    path: '/search',                query: SearchQuerySchema,   response: SearchResultSchema },
      } as const;
      ```
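
      A minimal sketch of how a single Lambda could dispatch requests from this map. It prefers the route
      with the most literal segments, so the result does not depend on declaration order. The `matchRoute`
      helper and its types are hypothetical.

      ```typescript
      // Sketch only: matchRoute, RouteDef, and RouteMatch are hypothetical names.
      interface RouteDef { method: string; path: string }
      interface RouteMatch { name: string; params: Record<string, string> }

      function matchRoute(
        routes: Record<string, RouteDef>,
        method: string,
        rawPath: string,
      ): RouteMatch | undefined {
        const actual = rawPath.split('/').filter(Boolean);
        let best: RouteMatch | undefined;
        let bestLiterals = -1;

        for (const [name, route] of Object.entries(routes)) {
          const expected = route.path.split('/').filter(Boolean);
          if (route.method !== method || expected.length !== actual.length) continue;

          const params: Record<string, string> = {};
          let literals = 0;
          const matches = expected.every((segment, i) => {
            if (segment.startsWith(':')) {
              params[segment.slice(1)] = decodeURIComponent(actual[i]);
              return true;
            }
            literals += 1;
            return segment === actual[i];
          });

          // More literal segments means a more specific route.
          if (matches && literals > bestLiterals) {
            best = { name, params };
            bestLiterals = literals;
          }
        }
        return best;
      }
      ```

      The matched `name` indexes back into `endpoints` to find the body, query, and response schemas.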
    </endpoint_route_map>
  </api_contract>

  <prerequisites>
    <environment_setup>
      - Node.js 20+ installed for development
      - pnpm or npm for package management
      - Modern browser (Chrome, Firefox, Safari, Edge)
    </environment_setup>
    <build_configuration>
      - Vite configured for static build output
      - Tailwind CSS v4 with @tailwindcss/vite plugin
      - React Router configured for client-side routing
      - Build output optimized for CDN delivery (code splitting, minification)
      - Source maps for debugging (optional in production)
    </build_configuration>
  </prerequisites>

  <core_data_entities>
    NOTE: The canonical type definitions for these entities are the Zod schemas in
    shared/src/schemas/. The descriptions below provide human-readable context; fields listed
    as Date are ISO 8601 datetime strings in the schemas (z.string().datetime()).
    When writing code, ALWAYS import types from @canopy/shared and never redefine them.

    <projects>
      See shared/src/schemas/project.ts for Zod schemas (CreateProjectSchema, UpdateProjectSchema, ProjectSchema).
      - id: string (uuid)
      - key: string (unique project key like "CAN", "PROJ", max 10 chars uppercase)
      - name: string (required, max 100 characters)
      - description: string (optional, markdown supported)
      - leadUserId: string (project lead)
      - defaultAssigneeId: string (optional, auto-assign new issues)
      - issueCounter: number (for generating issue keys like CAN-123)
      - createdAt: Date
      - updatedAt: Date
      - color: string (hex color for visual identification)
      - icon: string (emoji or icon name)
      - isArchived: boolean
      - settings: object (workflow customization, permissions)
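
      A minimal sketch of issue key generation from issueCounter, using a DynamoDB atomic counter so
      concurrent creates never receive the same number. It assumes the project is stored at
      `PROJ#{projectId}` / `METADATA` and that the parameters are passed to `UpdateCommand` from
      `@aws-sdk/lib-dynamodb`; both helper names are hypothetical.

      ```typescript
      // Sketch only: helper names and the item location are assumptions.
      function incrementCounterParams(tableName: string, projectId: string) {
        return {
          TableName: tableName,
          Key: { PK: `PROJ#${projectId}`, SK: 'METADATA' },
          UpdateExpression: 'ADD issueCounter :one', // atomic increment
          ConditionExpression: 'attribute_exists(PK)', // do not create a missing project
          ExpressionAttributeValues: { ':one': 1 },
          ReturnValues: 'UPDATED_NEW' as const, // response carries the new counter value
        };
      }

      function formatIssueKey(projectKey: string, counter: number): string {
        return `${projectKey}-${counter}`;
      }
      ```

      If the issue write fails after the increment, that number is skipped; keys stay unique but may have gaps.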
    </projects>

    <issues>
      See shared/src/schemas/issue.ts for Zod schemas (CreateIssueSchema, UpdateIssueSchema, IssueSchema, BulkUpdateIssuesSchema).
      - id: string (uuid)
      - projectId: string (required, references project)
      - key: string (generated, e.g., "CAN-123")
      - type: enum (Story, Bug, Task, Epic, Sub-task) — see IssueType in common.ts
      - status: string (references board column, e.g., "todo", "in-progress", "done")
      - summary: string (required, max 255 characters, the issue title)
      - description: string (optional, markdown supported, rich text)
      - priority: enum (Highest, High, Medium, Low, Lowest) — see Priority in common.ts
      - reporterId: string (who created the issue)
      - assigneeId: string (optional, who is working on it)
      - epicId: string (optional, parent epic for Stories/Tasks/Bugs)
      - parentId: string (optional, parent issue for Sub-tasks)
      - sprintId: string (optional, which sprint the issue is in)
      - storyPoints: number (optional, for estimation, 0.5-100)
      - labels: string[] (array of label IDs)
      - components: string[] (array of component IDs)
      - dueDate: Date (optional)
      - createdAt: Date
      - updatedAt: Date
      - resolvedAt: Date (optional, when marked done)
      - sortOrder: number (for manual ordering within columns/backlog)
      - timeEstimate: number (minutes, optional)
      - timeSpent: number (minutes, optional, logged work)
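
      The schemas do not enforce which issue types may use epicId and parentId. A minimal sketch of that
      check, assuming the rules above are meant to be strict; `hierarchyErrors` and its messages are hypothetical.

      ```typescript
      // Sketch only: hierarchyErrors is a hypothetical helper; the type is inlined for self-containment.
      type IssueKind = 'Epic' | 'Story' | 'Bug' | 'Task' | 'Sub-task';

      function hierarchyErrors(issue: { type: IssueKind; epicId?: string; parentId?: string }): string[] {
        const errors: string[] = [];
        const canHaveEpic = issue.type === 'Story' || issue.type === 'Task' || issue.type === 'Bug';
        if (issue.epicId && !canHaveEpic) {
          errors.push(`${issue.type} cannot have an epicId`);
        }
        if (issue.parentId && issue.type !== 'Sub-task') {
          errors.push(`${issue.type} cannot have a parentId`);
        }
        return errors; // empty when the links are allowed
      }
      ```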
    </issues>

    <sprints>
      See shared/src/schemas/sprint.ts for Zod schemas (CreateSprintSchema, UpdateSprintSchema, SprintSchema).
      - id: string (uuid)
      - projectId: string (required)
      - name: string (required, e.g., "Sprint 1", "Sprint 23")
      - goal: string (optional, sprint objective)
      - startDate: Date (optional, when sprint starts)
      - endDate: Date (optional, when sprint ends)
      - status: enum (future, active, completed) — see SprintStatus in common.ts
      - createdAt: Date
      - updatedAt: Date
      - completedAt: Date (optional)
      - velocity: number (calculated story points completed)
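
      A minimal sketch of the velocity calculation, assuming an issue counts as completed when its status
      maps to the done category and unestimated issues count as zero points. The `sprintPoints` helper and
      the `categoryOf` lookup (built from the board columns) are hypothetical.

      ```typescript
      // Sketch only: sprintPoints and categoryOf are hypothetical names.
      type Category = 'todo' | 'in_progress' | 'done';
      interface PointedIssue { sprintId?: string; status: string; storyPoints?: number }

      function sprintPoints(
        issues: PointedIssue[],
        sprintId: string,
        categoryOf: Record<string, Category>,
      ): { completed: number; total: number } {
        let completed = 0;
        let total = 0;
        for (const issue of issues) {
          if (issue.sprintId !== sprintId) continue;
          const points = issue.storyPoints ?? 0;
          total += points;
          if (categoryOf[issue.status] === 'done') completed += points;
        }
        return { completed, total };
      }
      ```

      Storing `completed` as velocity when the sprint completes keeps the value stable if issues move later.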
    </sprints>

    <boards>
      See shared/src/schemas/board.ts for Zod schemas (BoardSchema, BoardColumnSchema, UpdateBoardSchema).
      - id: string (uuid)
      - projectId: string (required)
      - name: string (default "Board", can have multiple boards per project)
      - columns: array of column objects:
        * id: string
        * name: string (e.g., "To Do", "In Progress", "Done")
        * statusCategory: enum (todo, in_progress, done) — see StatusCategory in common.ts
        * sortOrder: number
        * wipLimit: number (optional, work-in-progress limit)
        * color: string (optional, column header color)
      - filterQuery: string (optional, JQL-like filter for board)
      - swimlaneBy: enum (none, assignee, epic, priority)
    </boards>

    <users>
      - id: string (uuid)
      - name: string (required, display name)
      - email: string (required, for identification)
      - avatarUrl: string (optional, or use initials)
      - color: string (avatar background color)
      - role: enum (admin, member, viewer)
      - createdAt: Date
      - settings: object (theme preference, notification settings)
    </users>

    <labels>
      - id: string (uuid)
      - projectId: string (required)
      - name: string (required, e.g., "frontend", "urgent", "tech-debt")
      - color: string (hex color)
      - description: string (optional)
    </labels>

    <components>
      - id: string (uuid)
      - projectId: string (required)
      - name: string (required, e.g., "API", "UI", "Database")
      - description: string (optional)
      - leadUserId: string (optional, component owner)
    </components>

    <comments>
      See shared/src/schemas/comment.ts for Zod schemas (CreateCommentSchema, CommentSchema).
      - id: string (uuid)
      - issueId: string (required)
      - authorId: string (required)
      - body: string (required, markdown supported)
      - createdAt: Date
      - updatedAt: Date
      - isEdited: boolean
    </comments>

    <activity_log>
      - id: string (uuid)
      - issueId: string (required)
      - userId: string (who performed action)
      - action: string (e.g., "status_changed", "assigned", "comment_added")
      - field: string (optional, which field changed)
      - fromValue: string (optional, previous value)
      - toValue: string (optional, new value)
      - timestamp: Date
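
      A minimal sketch of deriving activity entries from an issue update by comparing old and new values.
      The `diffToActivity` helper, the `field_changed` fallback action, and JSON encoding of non-string
      values are assumptions.

      ```typescript
      // Sketch only: diffToActivity and the 'field_changed' action are assumptions.
      type FieldMap = Record<string, unknown>;
      interface ActivityChange { action: string; field: string; fromValue?: string; toValue?: string }

      const ACTION_BY_FIELD: Record<string, string> = {
        status: 'status_changed',
        assigneeId: 'assigned',
      };

      // fromValue and toValue are strings, so arrays and numbers are JSON-encoded.
      function toText(value: unknown): string | undefined {
        if (value === undefined) return undefined;
        return typeof value === 'string' ? value : JSON.stringify(value);
      }

      function diffToActivity(before: FieldMap, update: FieldMap): ActivityChange[] {
        return Object.keys(update)
          .filter((field) => update[field] !== undefined && toText(before[field]) !== toText(update[field]))
          .map((field) => ({
            action: ACTION_BY_FIELD[field] ?? 'field_changed',
            field,
            fromValue: toText(before[field]),
            toValue: toText(update[field]),
          }));
      }
      ```

      The caller would add id, issueId, userId, and timestamp to each entry before writing it.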
    </activity_log>

    <filters>
      - id: string (uuid)
      - projectId: string (optional, null for global filters)
      - name: string (required)
      - query: string (JQL-like query string)
      - ownerId: string (who created it)
      - isShared: boolean (visible to all users)
      - isFavorite: boolean
      - createdAt: Date
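
      The query grammar is specified under filter_syntax. A minimal sketch covering a small subset of it:
      `field = value` clauses joined by AND, with optional double quotes around values. Both helper names
      are assumptions; this is not Jira's JQL.

      ```typescript
      // Sketch only: the helper names are assumptions.
      interface Clause { field: string; value: string }

      function parseFilter(query: string): Clause[] {
        const trimmed = query.trim();
        if (trimmed === '') return []; // empty query matches everything
        return trimmed.split(/\s+AND\s+/i).map((part) => {
          const match = /^(\w+)\s*=\s*"?([^"]+?)"?$/.exec(part);
          if (!match) throw new Error(`Invalid clause: ${part}`);
          return { field: match[1], value: match[2] };
        });
      }

      function matchesFilter(issue: Record<string, unknown>, clauses: Clause[]): boolean {
        return clauses.every(({ field, value }) => {
          const actual = issue[field];
          // Array fields such as labels match when they contain the value.
          return Array.isArray(actual)
            ? actual.includes(value)
            : actual !== undefined && String(actual) === value;
        });
      }
      ```

      Splitting on AND also splits quoted values that contain the word, so OR, NOT, or free text would need a tokenizer.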
    </filters>

    <custom_fields>
      - id: string (uuid)
      - projectId: string (required)
      - name: string (required)
      - type: enum (text, number, date, select, multiselect, user)
      - options: string[] (for select/multiselect types)
      - isRequired: boolean
      - sortOrder: number
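
      A minimal sketch of validating a value against a custom field definition. The `isValidFieldValue`
      helper and the value encodings (dates and user IDs as strings, multiselect as a string array) are assumptions.

      ```typescript
      // Sketch only: the helper name and value encodings are assumptions.
      interface CustomFieldDef {
        type: 'text' | 'number' | 'date' | 'select' | 'multiselect' | 'user';
        options?: string[];
        isRequired: boolean;
      }

      function isValidFieldValue(field: CustomFieldDef, value: unknown): boolean {
        // A missing value is acceptable only for optional fields.
        if (value === undefined || value === null || value === '') return !field.isRequired;
        const options = field.options ?? [];
        switch (field.type) {
          case 'text':
          case 'user':
            return typeof value === 'string';
          case 'number':
            return typeof value === 'number' && Number.isFinite(value);
          case 'date':
            return typeof value === 'string' && !Number.isNaN(Date.parse(value));
          case 'select':
            return typeof value === 'string' && options.includes(value);
          case 'multiselect':
            return (
              Array.isArray(value) &&
              value.every((item) => options.includes(item)) &&
              (value.length > 0 || !field.isRequired)
            );
        }
      }
      ```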
    </custom_fields>
  </core_data_entities>

  <pages_and_interfaces>
    <global_layout>
      <top_navigation>
        - Height: 56px fixed header
        - Left side elements:
          * App logo/icon "Canopy" with leaf icon (links to home)
          * Global search input (Cmd+K to focus) with icon
        - Center elements:
          * Project selector dropdown (shows current project, quick switch)
          * Create button "+ Create" (primary action, opens issue create modal)
        - Right side elements:
          * Filter/saved searches icon
          * Notifications bell (future feature placeholder)
          * User avatar dropdown (profile, settings, theme toggle, logout)
        - Background: primary forest green (#1B4332) with white text
        - Sticky on scroll
      </top_navigation>

      <sidebar>
        - Width: 240px, collapsible to 60px (icons only)
        - Toggle with Cmd+[ or hamburger icon
        - Sections for current project:
          * Planning section header
            - Roadmap (timeline view)
            - Backlog (prioritized list)
            - Active Sprints (current work)
          * Board section header
            - Board (Kanban view)
          * Reports section header
            - Burndown Chart
            - Velocity Chart
            - Sprint Report
          * Project section header
            - Project Settings
            - Components
            - Labels
        - Bottom section:
          * All Projects link
          * Create Project button
          * Collapse sidebar toggle
        - Active item has accent background (#D4A373 at 20% opacity)
        - Hover state on items
        - Icons use Lucide React, 20x20px
        - Smooth collapse animation (200ms)
      </sidebar>

      <main_content>
        - Fills remaining space (fluid width)
        - Scrollable independently
        - Padding: 24px
        - Max content width: 1400px (centered on large screens)
        - Background: warm off-white (#FAF9F6)
      </main_content>
    </global_layout>

    <home_dashboard>
      - Landing page when no project selected
      - Shows:
        * Recent projects (cards with name, key, issue count)
        * Assigned to me (issues across all projects)
        * Recent activity feed
        * Quick stats (total issues, open, resolved this week)
      - "Create Project" prominent CTA if no projects exist
      - Welcome message for first-time users
    </home_dashboard>

    <project_selector>
      - Dropdown in header
      - Search input at top to filter projects
      - Shows: project icon, name, key
      - Recently viewed projects first
      - "View all projects" link at bottom
      - "Create new project" option
      - Keyboard navigation (arrow keys + Enter)
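
      A minimal sketch of the filtering and ordering above. The `selectorItems` helper, the `recentIds` list
      (most recent first), matching on name or key, and the alphabetical tie-break are assumptions.

      ```typescript
      // Sketch only: selectorItems and recentIds are hypothetical names.
      interface ProjectOption { id: string; name: string; key: string }

      function selectorItems(projects: ProjectOption[], search: string, recentIds: string[]): ProjectOption[] {
        const needle = search.trim().toLowerCase();
        // Recent projects rank by position; all others share the last rank.
        const rank = (id: string): number => {
          const index = recentIds.indexOf(id);
          return index === -1 ? recentIds.length : index;
        };
        return projects
          .filter((p) => p.name.toLowerCase().includes(needle) || p.key.toLowerCase().includes(needle))
          .sort((a, b) => rank(a.id) - rank(b.id) || a.name.localeCompare(b.name));
      }
      ```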
    </project_selector>

    <backlog_view>
      <header>
        - View title: "Backlog"
        - Sprint planning button (opens sprint planning mode)
        - Filter input (quick filter by text)
        - Create issue button (inline or modal)
        - Group by dropdown (None, Epic, Assignee, Priority)
        - Bulk actions when items selected
      </header>

      <sprint_sections>
        - Active/Future sprints shown at top as collapsible sections
        - Each sprint section shows:
          * Sprint name (editable inline)
          * Date range (start - end)
          * Story points: X of Y completed
          * Issue count
          * "Start Sprint" / "Complete Sprint" actions
          * Collapse/expand toggle
        - Issues within sprint are draggable
        - Drop zone highlights when dragging
      </sprint_sections>

      <backlog_section>
        - "Backlog" header with issue count
        - Story points total
        - All unscheduled issues
        - Drag issues up/down to prioritize
        - Drag issues into sprint sections to plan
        - Right-click context menu on issues
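
        A minimal sketch of computing sortOrder on drop with fractional (midpoint) ordering, so only the
        moved issue needs an update. It assumes ascending sortOrder values (IssueSchema defaults sortOrder
        to 0); the helper names and the 1024 gap are hypothetical.

        ```typescript
        // Sketch only: helper names and GAP are assumptions.
        const GAP = 1024;

        // prev and next are the sortOrder values of the neighbors at the drop position.
        function sortOrderBetween(prev?: number, next?: number): number {
          if (prev === undefined) return next === undefined ? GAP : next - GAP; // empty list or top
          if (next === undefined) return prev + GAP; // bottom
          return (prev + next) / 2;
        }

        // Evenly spaced values for rewriting a whole list in its current order.
        function renumber(count: number): number[] {
          return Array.from({ length: count }, (_item, i) => (i + 1) * GAP);
        }
        ```

        Repeated drops at the same spot halve the gap each time, so the list should be renumbered once
        neighbors get too close to separate.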
      </backlog_section>

      <issue_row>
        - Height: 40px minimum
        - Checkbox for bulk select (on hover or always visible)
        - Issue type icon (colored by type)
        - Issue key (e.g., "CAN-123", clickable to open detail)
        - Summary text (truncated with ellipsis)
        - Story points badge (if set)
        - Priority icon (arrow up/down, colored)
        - Labels (colored pills, max 2 visible + "+N more")
        - Assignee avatar (small, 24px)
        - Due date (if set, colored if overdue)
        - Drag handle (6 dots, appears on hover)
        - Hover: subtle background change
        - Selected: accent color left border
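
        A minimal sketch of the label overflow and overdue rules. Both helper names are hypothetical, and
        treating resolved issues as never overdue is an assumption.

        ```typescript
        // Sketch only: helper names and the resolved-issue rule are assumptions.
        function visibleLabels(labels: string[], max = 2): { shown: string[]; overflow?: string } {
          const hidden = labels.length - max;
          return {
            shown: labels.slice(0, max),
            overflow: hidden > 0 ? `+${hidden} more` : undefined,
          };
        }

        function isOverdue(issue: { dueDate?: string; resolvedAt?: string }, now: Date): boolean {
          if (!issue.dueDate || issue.resolvedAt) return false;
          return Date.parse(issue.dueDate) < now.getTime();
        }
        ```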
      </issue_row>

      <empty_state>
        - "Your backlog is empty"
        - "Create your first issue to get started"
        - Create issue button
        - Illustration (simple, minimal)
      </empty_state>
    </backlog_view>

    <board_view>
      <header>
        - View title: "Board" (or custom board name)
        - Active sprint selector (if multiple sprints)
        - Quick filter input
        - Filter dropdown (Assignee, Type, Priority, Label)
        - Swimlane toggle (None, Assignee, Epic)
        - Board settings (gear icon)
        - Fullscreen toggle
      </header>

      <kanban_board>
        - Horizontal scrolling container for columns
        - Column width: 300px fixed
        - Column gap: 16px
        - Each column:
          * Header with name and issue count
          * WIP limit indicator (if set, red when exceeded)
          * Add issue button (+ icon in header)
          * Scrollable issue card container
          * Drop zone styling when dragging over
        - Default columns: "To Do", "In Progress", "In Review", "Done"
        - Configurable columns per board
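
        There are four default columns but only three status categories, so two columns must share one.
        A minimal sketch, assuming "In Review" maps to in_progress and that the WIP indicator turns red only
        when the count is strictly above the limit; the names below are hypothetical.

        ```typescript
        // Sketch only: the In Review mapping and these names are assumptions.
        interface ColumnSeed {
          name: string;
          statusCategory: 'todo' | 'in_progress' | 'done';
          sortOrder: number;
          wipLimit?: number;
        }

        const DEFAULT_COLUMNS: ColumnSeed[] = [
          { name: 'To Do', statusCategory: 'todo', sortOrder: 0 },
          { name: 'In Progress', statusCategory: 'in_progress', sortOrder: 1 },
          { name: 'In Review', statusCategory: 'in_progress', sortOrder: 2 },
          { name: 'Done', statusCategory: 'done', sortOrder: 3 },
        ];

        // Compare against undefined so a limit of 0 is still enforced.
        function isWipExceeded(issueCount: number, wipLimit?: number): boolean {
          return wipLimit !== undefined && issueCount > wipLimit;
        }
        ```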
      </kanban_board>

      <issue_card>
        - Width: fills column (300px - padding)
        - Padding: 12px
        - Background: white
        - Border radius: 8px
        - Shadow: subtle (0 1px 3px rgba(0,0,0,0.1))
        - Content:
          * Issue type icon + Issue key (small, gray text)
          * Summary (2 lines max, truncate)
          * Story points badge (bottom left, if set)
          * Labels (small colored dots or pills, max 3)
          * Bottom row: assignee avatar + due date/flags
        - Hover: lift effect (shadow increase)
        - Dragging: elevated shadow, slight rotation
        - Click: opens issue detail panel
        - Keyboard: Enter to open, Space to select
      </issue_card>

      <swimlanes>
        - Horizontal dividers grouping cards
        - Swimlane header: grouping value (user name, epic name)
        - Collapse/expand individual swimlanes
        - "Unassigned" / "No Epic" swimlane for issues with no grouping value
        - Issue count per swimlane
      </swimlanes>
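
      One possible way to build the swimlanes for assignee and epic grouping. The types and
      groupIntoSwimlanes are hypothetical; alphabetical lane order and placing the fallback lane last are
      assumptions.

```typescript
// Hypothetical minimal issue shape for grouping.
interface LaneIssue {
  key: string;
  assignee?: string;
  epic?: string;
}

type LaneMode = "assignee" | "epic";

interface Swimlane {
  title: string;
  issues: LaneIssue[];
}

const FALLBACK_TITLE: Record<LaneMode, string> = { assignee: "Unassigned", epic: "No Epic" };

function groupIntoSwimlanes(issues: LaneIssue[], mode: LaneMode): Swimlane[] {
  const lanes = new Map<string, LaneIssue[]>();
  const ungrouped: LaneIssue[] = [];

  for (const issue of issues) {
    const value = issue[mode];
    if (value === undefined) {
      ungrouped.push(issue);
      continue;
    }
    const lane = lanes.get(value);
    if (lane) lane.push(issue);
    else lanes.set(value, [issue]);
  }

  // Assumption: named lanes are sorted alphabetically, the fallback lane goes last.
  const result: Swimlane[] = Array.from(lanes, ([title, items]) => ({ title, issues: items }));
  result.sort((a, b) => a.title.localeCompare(b.title));
  if (ungrouped.length > 0) result.push({ title: FALLBACK_TITLE[mode], issues: ungrouped });
  return result;
}
```

      Priority lanes could reuse the same grouping, sorted by priority level instead of by title.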

      <column_actions>
        - Add issue at top or bottom
        - Edit column name (click to edit)
        - Set WIP limit
        - Clear done items (archive)
        - Delete column (with confirmation)
      </column_actions>
    </board_view>

    <issue_detail_panel>
      <layout>
        - Slide-in panel from the right (width: 680px)
        - Modal overlay instead of the panel on smaller screens or when set in user preferences
        - Header with close button (X) and breadcrumb
        - Scrollable content area
        - Sticky action bar at bottom (optional)
      </layout>

      <header>
        - Issue type icon (with dropdown to change type)
        - Issue key "CAN-123" (clickable to copy link)
        - Actions: Watch, Share, More (dropdown: move, clone, delete)
        - Close button
      </header>

      <main_content>
        - Summary field (large, editable, auto-focus on new)
        - Status dropdown (with transition animation)
        - Description field:
          * Markdown editor with preview toggle
          * Toolbar: bold, italic, code, link, list, image
          * Placeholder: "Add a description..."
          * Auto-save on blur
        - Child issues section (for Epics):
          * List of linked stories/tasks/bugs
          * Progress bar (X of Y done)
          * "Link issue" button
        - Sub-tasks section (for Stories/Tasks/Bugs):
          * Inline sub-task list
          * Checkbox to complete
          * "Add sub-task" input
          * Progress indicator
        - Activity section:
          * Tabs: All, Comments, History
          * Comment input with markdown support
          * Activity feed (toggle between newest first and oldest first)
          * @ mentions with user autocomplete
      </main_content>

      <detail_sidebar>
        - Width: 200px, right side of panel
        - Fields (each with label and value):
          * Assignee (avatar + name, dropdown to change)
          * Reporter (avatar + name, usually read-only)
          * Priority (icon + text, dropdown)
          * Labels (pills, multi-select dropdown)
          * Sprint (dropdown to move between sprints)
          * Epic (dropdown to link/unlink)
          * Story Points (number input)
          * Due Date (date picker)
          * Components (multi-select)
          * Time Tracking:
            - Estimate (e.g., "2h", "1d")
            - Time Spent (e.g., "3h 30m")
            - Log work button
        - Custom fields section (if any defined)
        - Created/Updated timestamps at bottom
      </detail_sidebar>

      <keyboard_shortcuts>
        - Escape: close panel
        - E: edit summary
        - M: assign to me
        - A: open assignee dropdown
        - L: open labels dropdown
        - P: open priority dropdown
        - C: focus comment input
      </keyboard_shortcuts>
    </issue_detail_panel>

    <create_issue_modal>
      - Modal overlay (500px width)
      - Form fields:
        * Project selector (if not in project context)
        * Issue type dropdown (Story, Bug, Task, Sub-task)
        * Summary input (required, auto-focus)
        * Description (markdown editor, collapsible)
        * Assignee dropdown
        * Priority dropdown (default: Medium)
        * Labels multi-select
        * Sprint dropdown
        * Epic dropdown (for linking)
        * Story points input
        * Due date picker
      - Actions:
        * "Create" button (primary)
        * "Create another" checkbox
        * Cancel button
      - Keyboard: Cmd+Enter to submit
      - Validation: Summary required, show inline errors
    </create_issue_modal>

    <sprint_planning_view>
      <layout>
        - Split view: left = backlog, right = sprint
        - Resizable divider
        - Tabbed view instead of split view on smaller screens
      </layout>

      <sprint_selector>
        - Dropdown to select which sprint to plan
        - "Create Sprint" button
        - Sprint details: name, dates, goal
        - Edit sprint inline
      </sprint_selector>

      <planning_actions>
        - Capacity planning (story points available)
        - Auto-assign based on component ownership
        - Filter backlog by epic, label, etc.
        - Drag issues from backlog to sprint
        - Bulk add selected issues
      </planning_actions>

      <sprint_commitment>
        - Story points committed vs capacity
        - Issue count in sprint
        - Warning if over capacity
        - "Start Sprint" button (sets status to active)
      </sprint_commitment>
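
      A small sketch of the committed-versus-capacity summary. The names are hypothetical, and counting
      unestimated issues as zero points is an assumption.

```typescript
// Hypothetical shape: only the field needed for the summary.
interface PlannedIssue {
  storyPoints?: number;
}

interface Commitment {
  issueCount: number;
  committed: number;
  remaining: number;
  overCapacity: boolean;
}

function sprintCommitment(issues: PlannedIssue[], capacity: number): Commitment {
  // Assumption: issues without an estimate contribute 0 points.
  const committed = issues.reduce((sum, issue) => sum + (issue.storyPoints ?? 0), 0);
  return {
    issueCount: issues.length,
    committed,
    remaining: capacity - committed, // negative when over capacity
    overCapacity: committed > capacity,
  };
}
```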
    </sprint_planning_view>

    <roadmap_view>
      <timeline_display>
        - Horizontal timeline (weeks/months)
        - Epics as horizontal bars
        - Bar length = epic duration (start to due date)
        - Bar color = epic status or custom color
        - Drag bars to adjust dates
        - Resize bar ends to change duration
      </timeline_display>
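
      The date-to-pixel mapping behind the bars can be sketched as follows. All names are hypothetical; dates
      are ISO datetime strings as in the shared schemas, and the sketch assumes an inclusive due date and a
      pxPerDay value derived from the zoom level.

```typescript
const MS_PER_DAY = 86400000;

// Hypothetical shape; dates are ISO datetime strings, as in the shared schemas.
interface EpicSpan {
  start: string;
  due: string;
}

// Work in whole UTC days so daylight saving changes cannot shift a bar.
const dayNumber = (iso: string): number => Math.floor(Date.parse(iso) / MS_PER_DAY);
const isoDate = (day: number): string => new Date(day * MS_PER_DAY).toISOString();

function barGeometry(epic: EpicSpan, viewStart: string, pxPerDay: number) {
  const start = dayNumber(epic.start);
  return {
    left: (start - dayNumber(viewStart)) * pxPerDay,
    // Assumption: the due date is inclusive, so a one-day epic is one day wide.
    width: (dayNumber(epic.due) - start + 1) * pxPerDay,
  };
}

// Dragging shifts both dates by the same number of whole days.
function dragBar(epic: EpicSpan, deltaPx: number, pxPerDay: number): EpicSpan {
  const days = Math.round(deltaPx / pxPerDay);
  return { start: isoDate(dayNumber(epic.start) + days), due: isoDate(dayNumber(epic.due) + days) };
}

// Resizing the right end moves only the due date, never before the start date.
function resizeEnd(epic: EpicSpan, deltaPx: number, pxPerDay: number): EpicSpan {
  const due = dayNumber(epic.due) + Math.round(deltaPx / pxPerDay);
  return { start: epic.start, due: isoDate(Math.max(due, dayNumber(epic.start))) };
}
```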

      <epic_list>
        - Left sidebar showing all epics
        - Expand epic to see child issues
        - Progress bar for each epic
        - Create epic button
        - Filter epics
      </epic_list>

      <timeline_controls>
        - Zoom: day, week, month, quarter
        - Scroll to today button
        - Date range picker
        - Show/hide completed
      </timeline_controls>

      <dependencies>
        - Draw dependency lines between epics (future feature)
        - Visual indicator if dependency conflict
      </dependencies>
    </roadmap_view>

    <reports_dashboard>
      <burndown_chart>
        - X-axis: sprint days
        - Y-axis: story points remaining
        - Ideal line (gray dashed)
        - Actual line (accent color)
        - Scope changes indicated
        - Hover for daily details
        - Sprint selector dropdown
      </burndown_chart>
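
      A minimal sketch of the two burndown series, assuming a hypothetical list of per-day point changes
      (negative for completed work, flagged when caused by a scope change). Day 0 is taken to be sprint start,
      and the ideal line is assumed to fall linearly from the initial commitment to zero.

```typescript
// Hypothetical event: a change in remaining points on a given sprint day.
interface BurndownEvent {
  day: number;
  delta: number;
  scopeChange: boolean;
}

interface BurndownPoint {
  day: number;
  ideal: number;
  actual: number;
  scopeDelta: number;
}

const sumDeltas = (events: BurndownEvent[]): number => events.reduce((sum, e) => sum + e.delta, 0);

function buildBurndown(committed: number, sprintDays: number, events: BurndownEvent[]): BurndownPoint[] {
  const points: BurndownPoint[] = [];
  let actual = committed;
  for (let day = 0; day <= sprintDays; day++) {
    const today = events.filter((e) => e.day === day);
    actual += sumDeltas(today);
    points.push({
      day,
      // Assumption: the ideal line ignores later scope changes.
      ideal: (committed * (sprintDays - day)) / sprintDays,
      actual,
      scopeDelta: sumDeltas(today.filter((e) => e.scopeChange)),
    });
  }
  return points;
}
```

      A nonzero scopeDelta identifies the days to flag as scope changes. For an active sprint, the actual
      series would be cut off at the current day.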

      <velocity_chart>
        - Bar chart of last 5-10 sprints
        - Committed vs completed story points
        - Average velocity line
        - Click bar to view sprint details
      </velocity_chart>

      <sprint_report>
        - Sprint summary stats
        - Completed issues list
        - Incomplete issues list (carried over)
        - Issues added during the sprint
        - Issues removed during the sprint
        - Commitment accuracy percentage
      </sprint_report>
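
      One way to derive the report, assuming snapshots of the sprint's issues are kept at start and at
      completion. The names are hypothetical, and the accuracy formula (completed share of the originally
      committed points) is an assumption, since the spec does not define it.

```typescript
// Hypothetical snapshot entry.
interface ReportIssue {
  key: string;
  points: number;
  done: boolean;
}

const totalPoints = (issues: ReportIssue[]): number => issues.reduce((sum, i) => sum + i.points, 0);

function sprintReport(atStart: ReportIssue[], atEnd: ReportIssue[]) {
  const startKeys = new Set(atStart.map((i) => i.key));
  const endKeys = new Set(atEnd.map((i) => i.key));
  const completed = atEnd.filter((i) => i.done);
  const completedKeys = new Set(completed.map((i) => i.key));

  // Assumption: work added mid-sprint does not count toward accuracy.
  const committed = totalPoints(atStart);
  const delivered = totalPoints(atStart.filter((i) => completedKeys.has(i.key)));

  return {
    completed,
    notCompleted: atEnd.filter((i) => !i.done),
    added: atEnd.filter((i) => !startKeys.has(i.key)),
    removed: atStart.filter((i) => !endKeys.has(i.key)),
    accuracyPercent: committed === 0 ? 0 : Math.round((delivered / committed) * 100),
  };
}
```

      Snapshots miss an issue that was both added and removed mid-sprint; the activity log would be needed
      to report those.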

      <cumulative_flow>
        - Area chart of issue counts over time
        - Stacked by status category
        - A widening band indicates a bottleneck in that category
        - Date range selector
      </cumulative_flow>
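
      A sketch of how the stacked series could be rebuilt by replaying status changes. The three category
      names come from StatusCategory in the shared schemas; the StatusChange shape is an assumption, as is
      the rule that same-day changes arrive in chronological order.

```typescript
// StatusCategory is "todo" | "in_progress" | "done".
import type { StatusCategory } from "@canopy/shared";

// Hypothetical record; creating an issue counts as a change into its first category.
interface StatusChange {
  issueKey: string;
  day: number;
  category: StatusCategory;
}

function cumulativeFlow(changes: StatusChange[], days: number): Record<StatusCategory, number>[] {
  // Array sort is stable, so same-day changes keep their input order.
  const sorted = changes.slice().sort((a, b) => a.day - b.day);
  const current = new Map<string, StatusCategory>();
  const rows: Record<StatusCategory, number>[] = [];
  let next = 0;

  for (let day = 0; day < days; day++) {
    // Apply every change up to and including this day.
    while (next < sorted.length && sorted[next].day <= day) {
      current.set(sorted[next].issueKey, sorted[next].category);
      next++;
    }
    const row: Record<StatusCategory, number> = { todo: 0, in_progress: 0, done: 0 };
    current.forEach((category) => {
      row[category]++;
    });
    rows.push(row);
  }
  return rows;
}
```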

      <pie_charts>
        - Issues by type
        - Issues by priority
        - Issues by assignee
        - Issues by label
        - Click slice to filter board
      </pie_charts>
    </reports_dashboard>

    <project_settings>
      <general_settings>
        - Project name and key (key not editable after creation)
        - Project description
        - Project lead
        - Default assignee
        - Project icon/avatar
        - Project color
      </general_settings>

      <issue_types>
        - Enable/disable issue types for project
        - Custom issue types (future)
        - Default type for new issues
      </issue_types>

      <workflow_settings>
        - Board columns configuration
        - Status mapping
        - Transitions (which status can go to which)
        - Auto-assign rules (future)
      </workflow_settings>
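
      Transitions can be modeled as an adjacency list. In this sketch the status names come from the default
      columns, but the allowed edges and the function name are purely illustrative.

```typescript
// Maps each status to the statuses reachable from it.
type Workflow = Record<string, string[] | undefined>;

// Hypothetical edges, not a required default.
const exampleWorkflow: Workflow = {
  "To Do": ["In Progress"],
  "In Progress": ["To Do", "In Review"],
  "In Review": ["In Progress", "Done"],
  Done: ["In Review"],
};

function canTransition(workflow: Workflow, from: string, to: string): boolean {
  // Reordering within a column keeps the same status and is always allowed.
  if (from === to) return true;
  // By default, any status can transition to any other.
  const allowed = workflow[from];
  return allowed === undefined || allowed.includes(to);
}
```

      Placing a check like this in the shared/ package would let the board reject an invalid drop and the
      Lambda handler enforce the same rule.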

      <labels_management>
        - List all project labels
        - Create new label (name + color)
        - Edit label
        - Delete label (with impact warning)
      </labels_management>

      <components_management>
        - List all components
        - Create component (name, description, lead)
        - Edit component
        - Delete component
      </components_management>

      <custom_fields>
        - List custom fields
        - Create field (name, type, options)
        - Edit field
        - Delete field (with impact warning)
        - Reorder fields
      </custom_fields>

      <danger_zone>
        - Archive project (reversible)
        - Delete project (requires confirmation, irreversible)
        - Export project data (JSON)
      </danger_zone>
    </project_settings>

    <global_search>
      <search_modal>
        - Cmd+K to open
        - Large search input with icon
        - Search as you type (debounced 200ms)
        - Results grouped: Issues, Projects, People
      </search_modal>

      <search_results>
        - Issue results show: type icon, key, summary, project
        - Project results show: icon, name, key
        - User results show: avatar, name
        - Highlight matched text
        - Keyboard navigation
        - Enter to select, Escape to close
      </search_results>

      <advanced_search>
        - JQL-like query input
        - Syntax help tooltip
        - Save as filter
        - Recent searches
      </advanced_search>

      <filter_syntax>
        - project = "CAN" (project key)
        - type = Bug (issue type)
        - status = "In Progress" (status name)
        - priority = High (priority level)
        - assignee = "John" (user name)
        - assignee = EMPTY (unassigned)
        - sprint = "Sprint 1" (sprint name)
        - sprint = ACTIVE (current sprint)
        - epic = "CAN-10" (epic issue key)
        - labels = "frontend" (label name)
        - text ~ "search term" (full-text search)
        - created >= -7d (relative dates)
        - due < 2024-01-15 (absolute dates)
        - storyPoints > 5 (numeric comparison)
        - AND, OR, NOT operators
        - Parentheses for grouping
        - ORDER BY field ASC/DESC
      </filter_syntax>
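
      A recursive-descent sketch covering a subset of this syntax: comparisons, EMPTY, AND, OR, NOT, and
      parentheses. ACTIVE, relative dates, and ORDER BY are omitted. All names are hypothetical; the precedence
      (NOT, then AND, then OR) is an assumption, and a substring match stands in for full-text search.

```typescript
type FieldValue = string | number | string[] | undefined;
type FilterIssue = Record<string, FieldValue>; // hypothetical flattened issue
type Predicate = (issue: FilterIssue) => boolean;

const OPERATORS = ["=", ">", "<", ">=", "<=", "~"];

// Splits into quoted strings, operators, parentheses, and bare words.
function tokenize(query: string): string[] {
  return query.match(/"[^"]*"|>=|<=|[=<>~()]|[^\s=<>~()"]+/g) ?? [];
}

function compare(actual: FieldValue, op: string, raw: string): boolean {
  if (raw === "EMPTY") {
    return actual === undefined || actual === "" || (Array.isArray(actual) && actual.length === 0);
  }
  if (actual === undefined) return false;
  // Multi-value fields such as labels match when any entry matches.
  if (Array.isArray(actual)) return actual.some((item) => compare(item, op, raw));
  const value = raw.replace(/^"|"$/g, "");
  if (op === "~") return String(actual).toLowerCase().includes(value.toLowerCase());
  // Numbers compare numerically; strings (including ISO dates) compare lexicographically.
  const order =
    typeof actual === "number" ? actual - Number(value) : actual < value ? -1 : actual > value ? 1 : 0;
  switch (op) {
    case "=": return order === 0;
    case ">": return order > 0;
    case "<": return order < 0;
    case ">=": return order >= 0;
    default: return order <= 0;
  }
}

function parseFilter(query: string): Predicate {
  const tokens = tokenize(query);
  let pos = 0;

  function take(): string {
    if (pos >= tokens.length) throw new Error("Unexpected end of query");
    return tokens[pos++];
  }

  function accept(word: string): boolean {
    if (tokens[pos] !== word) return false;
    pos++;
    return true;
  }

  // Assumed precedence: OR binds loosest, then AND, then NOT.
  function parseOr(): Predicate {
    let left = parseAnd();
    while (accept("OR")) {
      const a = left;
      const b = parseAnd();
      left = (issue) => a(issue) || b(issue);
    }
    return left;
  }

  function parseAnd(): Predicate {
    let left = parseUnary();
    while (accept("AND")) {
      const a = left;
      const b = parseUnary();
      left = (issue) => a(issue) && b(issue);
    }
    return left;
  }

  function parseUnary(): Predicate {
    if (accept("NOT")) {
      const inner = parseUnary();
      return (issue) => !inner(issue);
    }
    if (accept("(")) {
      const inner = parseOr();
      if (!accept(")")) throw new Error("Missing closing parenthesis");
      return inner;
    }
    const field = take();
    const op = take();
    const raw = take();
    if (!OPERATORS.includes(op)) throw new Error(`Unknown operator: ${op}`);
    if (raw === "EMPTY" && op !== "=") throw new Error("EMPTY requires =");
    return (issue) => compare(issue[field], op, raw);
  }

  const predicate = parseOr();
  if (pos < tokens.length) throw new Error(`Unexpected token: ${tokens[pos]}`);
  return predicate;
}
```

      Usage: issues.filter(parseFilter('priority = High AND labels = "urgent"')). Ordered comparisons on
      priority would need a rank lookup, because this version compares strings alphabetically.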
    </global_search>

    <user_profile_settings>
      <profile_section>
        - Avatar: upload an image or use initials
        - Display name
        - Email (identifier)
        - Avatar background color
      </profile_section>

      <preferences>
        - Theme: Light / Dark / System
        - Default project (auto-select on login)
        - Sidebar collapsed by default
        - Issue detail: panel or modal
        - Date format preference
        - Notifications (future)
      </preferences>

      <data_management>
        - Export all data (JSON backup)
        - Import data (restore from backup)
        - Clear all data (reset app)
      </data_management>
    </user_profile_settings>

    <keyboard_shortcuts_reference>
      - Global:
        * Cmd+K: Global search
        * Cmd+[: Toggle sidebar
        * C: Create issue (when not in input)
        * /: Focus filter input
      - Navigation:
        * G then B: Go to Board
        * G then L: Go to Backlog
        * G then R: Go to Roadmap
        * G then S: Go to Settings
      - Board:
        * Arrow keys: Navigate cards
        * Enter: Open issue detail
        * Space: Select card
        * M: Assign to me
        * T: Change type
        * P: Change priority
      - Issue detail:
        * Escape: Close panel
        * E: Edit summary
        * M: Assign to me
        * A: Change assignee
        * L: Change labels
        * P: Change priority
        * C: Add comment
        * Cmd+Enter: Save and close
      - Press ? to display this reference in a modal
    </keyboard_shortcuts_reference>
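
    A sketch of resolving the letter and symbol shortcuts, including "G then X" sequences and the two meanings
    of C. Action names, the 1 second sequence timeout, and letting the active scope override global bindings
    are assumptions. Cmd chords and navigation keys are left to a separate handler.

```typescript
type ShortcutScope = "global" | "board" | "detail";

// Hypothetical action names for a subset of the shortcuts.
const BINDINGS: Record<ShortcutScope, Record<string, string | undefined>> = {
  global: {
    c: "createIssue",
    "/": "focusFilter",
    "?": "showShortcuts",
    "g b": "goBoard",
    "g l": "goBacklog",
    "g r": "goRoadmap",
    "g s": "goSettings",
  },
  board: { m: "assignToMe", t: "changeType", p: "changePriority" },
  detail: { e: "editSummary", a: "changeAssignee", l: "changeLabels", c: "addComment" },
};

function createShortcutResolver(timeoutMs = 1000) {
  let prefixAt: number | null = null; // time at which G was pressed

  return (key: string, scope: ShortcutScope, now: number, inInput: boolean): string | undefined => {
    const pending = prefixAt !== null && now - prefixAt <= timeoutMs;
    prefixAt = null;
    if (inInput) return undefined; // never hijack typing

    const k = key.toLowerCase();
    if (pending) return BINDINGS.global[`g ${k}`];
    if (k === "g") {
      prefixAt = now;
      return undefined;
    }
    // Assumption: the active scope wins over global bindings.
    return BINDINGS[scope][k] ?? BINDINGS.global[k];
  };
}
```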
  </pages_and_interfaces>

  <core_functionality>
    <issue_management>
      - Create issue: modal or inline quick create
      - Edit issue: inline editing in detail panel
      - Delete issue: with confirmation, option to archive instead
      - Clone issue: duplicate with new key
      - Move issue: change project (updates key prefix)
      - Link issues: parent-child (epic-story, story-subtask)
      - Watch issue: track changes (local notification)
      - Share issue: copy link to clipboard
      - Bulk operations: multi-select and batch update
        * Change assignee
        * Change priority
        * Add/remove labels
        * Move to sprint
        * Delete selected
    </issue_management>

    <sprint_management>
      - Create sprint: name, goal, optional dates
      - Edit sprint: update name, goal, dates
      - Start sprint: activate sprint, set start date
      - Complete sprint: move incomplete issues to the backlog or the next sprint
      - Delete sprint: move all of its issues to the backlog
      - Sprint velocity: auto-calculated on completion
      - Sprint planning: drag issues into sprint
      - Sprint reports: burndown, completion stats
    </sprint_management>
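
    Sprint completion can be sketched as a pure function. The names are hypothetical; as in the spec,
    sprintId is optional, so a backlog issue has none, and velocity is the story points completed.

```typescript
// Hypothetical shape; an issue without a sprintId is in the backlog.
interface SprintIssue {
  key: string;
  sprintId?: string;
  done: boolean;
  storyPoints?: number;
}

function completeSprint(issues: SprintIssue[], sprintId: string, moveTo: string | undefined) {
  const inSprint = (issue: SprintIssue): boolean => issue.sprintId === sprintId;

  // Velocity counts only the points of finished issues.
  const velocity = issues
    .filter((issue) => inSprint(issue) && issue.done)
    .reduce((sum, issue) => sum + (issue.storyPoints ?? 0), 0);

  // Finished issues stay attached to the sprint; unfinished ones move on.
  const updated = issues.map((issue) =>
    inSprint(issue) && !issue.done ? { ...issue, sprintId: moveTo } : issue,
  );

  return { issues: updated, velocity };
}
```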

    <board_management>
      - Drag and drop cards between columns
      - Drag to reorder within column
      - Column WIP limits with visual warning
      - Quick filters: assignee, type, priority
      - Swimlanes: group by assignee, epic, or priority
      - Multiple boards per project (future)
      - Board filter: show only sprint or all project issues
    </board_management>

    <backlog_management>
      - Drag to reorder (priority)
      - Drag into sprints (planning)
      - Grouping: by epic, assignee, priority
      - Filtering: quick text search, advanced filter
      - Bulk selection and actions
      - Story point totals
      - Sprint sections with capacity
    </backlog_management>
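
    The spec stores order in each issue's numeric sortOrder field. One option for computing it is fractional
    ranking, sketched here with hypothetical names and an arbitrary step size: a dropped issue gets a rank
    between its neighbors, so a reorder writes one item instead of the whole list.

```typescript
const RANK_STEP = 1024; // arbitrary spacing, an assumption

// Returns a rank between two neighbors, or null when float precision is exhausted.
function rankBetween(before: number | undefined, after: number | undefined): number | null {
  if (before === undefined) return after === undefined ? RANK_STEP : after - RANK_STEP;
  if (after === undefined) return before + RANK_STEP;
  const mid = (before + after) / 2;
  return mid > before && mid < after ? mid : null;
}

// Evenly spaced ranks to reassign to the whole list when rankBetween returns null.
function rebalancedRanks(count: number): number[] {
  return Array.from({ length: count }, (_, index) => (index + 1) * RANK_STEP);
}
```

    The same approach would cover reordering cards within a board column.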

    <epic_management>
      - Create epic: special issue type
      - Link issues to epic: from issue detail or bulk
      - Epic progress: calculated from child issues
      - Epic timeline: roadmap view
      - Epic color: for visual identification
      - Epic summary panel: aggregate stats
    </epic_management>
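
    A minimal sketch of epic progress, assuming it is based on issue count ("X of Y done") rather than story
    points. The names are hypothetical.

```typescript
// Hypothetical shape: only completion matters for a count-based progress bar.
interface ChildIssue {
  done: boolean;
}

function epicProgress(children: ChildIssue[]) {
  const done = children.filter((child) => child.done).length;
  const total = children.length;
  return {
    label: `${done} of ${total} done`,
    // Assumption: an epic with no children reports 0%.
    percent: total === 0 ? 0 : Math.round((done / total) * 100),
  };
}
```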

    <filtering_and_search>
      - Quick filter: text search in current view
      - JQL-like query language
      - Save filters for reuse
      - Share filters (exportable)
      - Recent searches history
      - Full-text search using MiniSearch
      - Search across: summary, description, comments
      - Filter by: project, type, status, priority, assignee, labels, etc.
    </filtering_and_search>

    <data_persistence>
      - All data stored in DynamoDB via Lambda API
      - React Query for caching, optimistic updates, and background refetching
      - Automatic saving (no save button): each mutation fires an API call
      - Export: JSON backup of all data via API
      - Import: restore from JSON backup via API
    </data_persistence>
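
    A library-free sketch of the optimistic update pattern: snapshot, apply, then confirm or roll back. A plain
    Map stands in for the React Query cache, and the save callback is a hypothetical API client.

```typescript
// Hypothetical cached shape.
interface CachedIssue {
  key: string;
  status: string;
}

type SaveIssue = (key: string, patch: Partial<CachedIssue>) => Promise<CachedIssue>;

async function optimisticUpdate(
  cache: Map<string, CachedIssue>, // stand-in for the query cache
  key: string,
  patch: Partial<CachedIssue>,
  save: SaveIssue,
): Promise<boolean> {
  const previous = cache.get(key);
  if (!previous) throw new Error(`Issue ${key} is not cached`);

  // Show the change immediately, before the request resolves.
  cache.set(key, { ...previous, ...patch });
  try {
    // Replace the optimistic value with the server's version.
    cache.set(key, await save(key, patch));
    return true;
  } catch (error) {
    // Restore the snapshot; the caller can show an error toast.
    cache.set(key, previous);
    return false;
  }
}
```

    With React Query's useMutation, the snapshot and optimistic write belong in onMutate, the rollback in
    onError, and a refetch in onSettled.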

    <time_tracking>
      - Estimate: set time estimate on issues
      - Log work: record time spent
      - Time format: "2h 30m", "1d", "3h"
      - Time rollup: epic total summed from child issues
      - Remaining estimate: calculated from estimate and time spent
      - Time report: per issue, per sprint, per user
    </time_tracking>
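
    A sketch of parsing and formatting these durations as minutes. The function names are hypothetical;
    treating 1d as an 8-hour working day and clamping the remaining estimate at zero are assumptions.

```typescript
// Assumption: one day means 8 working hours.
const MINUTES_PER = { d: 480, h: 60, m: 1 };

// Returns total minutes, or null if any part is not a whole number followed by d, h, or m.
function parseDuration(input: string): number | null {
  let total = 0;
  for (const part of input.trim().toLowerCase().split(/\s+/)) {
    const match = /^(\d+)([dhm])$/.exec(part);
    if (!match) return null;
    total += Number(match[1]) * MINUTES_PER[match[2] as keyof typeof MINUTES_PER];
  }
  return total;
}

function formatDuration(minutes: number): string {
  const days = Math.floor(minutes / MINUTES_PER.d);
  const hours = Math.floor((minutes % MINUTES_PER.d) / MINUTES_PER.h);
  const mins = minutes % MINUTES_PER.h;
  const parts: string[] = [];
  if (days > 0) parts.push(`${days}d`);
  if (hours > 0) parts.push(`${hours}h`);
  if (mins > 0) parts.push(`${mins}m`);
  return parts.join(" ") || "0m";
}

// Assumption: logging more time than estimated leaves 0 remaining.
function remainingEstimate(estimate: number, spent: number): number {
  return Math.max(0, estimate - spent);
}
```

    Storing minutes keeps epic rollups and time reports as plain sums.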

    <activity_logging>
      - Track all changes to issues
      - Activity types: created, updated, commented, status changed, etc.
      - Show in issue detail activity tab
      - Activity feed on dashboard
      - No external logging (local only)
    </activity_logging>
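
    One way to generate "updated" and "status changed" entries is to diff the issue before and after a write.
    The field names come from the issues and activity_log entities; the helper names in this sketch are hypothetical.

```typescript
// Subset of the issue fields.
interface TrackedIssue {
  summary: string;
  status: string;
  assigneeId?: string;
  labels: string[];
}

interface ActivityEntry {
  action: "updated" | "status_changed";
  field: keyof TrackedIssue;
  fromValue?: string;
  toValue?: string;
}

function diffActivity(before: TrackedIssue, after: TrackedIssue): ActivityEntry[] {
  const fields: (keyof TrackedIssue)[] = ["summary", "status", "assigneeId", "labels"];
  return fields
    // JSON comparison handles arrays by value; reordered labels count as a change.
    .filter((field) => JSON.stringify(before[field]) !== JSON.stringify(after[field]))
    .map((field): ActivityEntry => ({
      action: field === "status" ? "status_changed" : "updated",
      field,
      fromValue: before[field]?.toString(),
      toValue: after[field]?.toString(),
    }));
}
```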

    <import_export>
      - Export project to JSON
      - Export all data to JSON
      - Import project from JSON
      - Import from CSV (basic format)
      - Data portability for backup
      - Clear all data option
    </import_export>
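
    A minimal sketch of the CSV import step, assuming "basic format" means comma-separated values with a header
    row and double-quote escaping. The function names are hypothetical.

```typescript
// Handles quoted fields, escaped quotes (""), and LF or CRLF line endings.
function parseCsv(text: string): string[][] {
  const rows: string[][] = [];
  let row: string[] = [];
  let field = "";
  let quoted = false;

  for (let i = 0; i < text.length; i++) {
    const ch = text[i];
    if (quoted) {
      if (ch === '"' && text[i + 1] === '"') {
        field += '"';
        i++;
      } else if (ch === '"') {
        quoted = false;
      } else {
        field += ch;
      }
    } else if (ch === '"') {
      quoted = true;
    } else if (ch === ",") {
      row.push(field);
      field = "";
    } else if (ch === "\n") {
      row.push(field);
      rows.push(row);
      row = [];
      field = "";
    } else if (ch !== "\r") {
      field += ch;
    }
  }
  // Flush the last row when the file has no trailing newline.
  if (field !== "" || row.length > 0) {
    row.push(field);
    rows.push(row);
  }
  return rows;
}

// Assumption: the first row holds the column names.
function csvToRecords(text: string): Record<string, string>[] {
  const [header = [], ...body] = parseCsv(text);
  return body.map((cells) => {
    const record: Record<string, string> = {};
    header.forEach((column, index) => {
      record[column] = cells[index] ?? "";
    });
    return record;
  });
}
```

    Each record would still need validation against the shared Zod schemas before it is written.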
  </core_functionality>

  <aesthetic_guidelines>
    <design_fusion>
      The design combines:
      - COLORS: Forest canopy palette (deep greens, warm earth tones, amber accents)
      - TYPOGRAPHY: Space Grotesk for headers (geometric, modern) + DM Sans for body (clean, readable)
      - LAYOUT: JIRA-inspired information density with better whitespace
      - DETAILS: Subtle organic touches (rounded corners, soft shadows, natural color transitions)

      The result should look distinctive, professional, and functional while avoiding the purple gradients,
      excessive rounded corners, and generic "modern" look typical of AI-generated interfaces.
    </design_fusion>

    <color_palette>
      <primary_colors>
        - Forest Green (primary): #1B4332 - main brand color, nav bar, primary buttons
        - Sage (secondary): #52796F - secondary buttons, highlights
        - Amber (accent): #D4A373 - CTAs, active states, links
        - Deep Teal: #2D6A4F - hover states, secondary emphasis
      </primary_colors>

      <background_colors>
        - Page Background: #FAF9F6 (warm off-white, not pure white)
        - Card Background: #FFFFFF
        - Sidebar Background: #F5F3EF
        - Hover Background: #F0EDE8
        - Selected Background: rgba(212, 163, 115, 0.15) (amber tint)
      </background_colors>

      <text_colors>
        - Primary Text: #2D3748 (rich charcoal, not pure black)
        - Secondary Text: #5A6578 (medium gray)
        - Tertiary Text: #8896A6 (light gray)
        - Link Text: #D4A373 (amber accent)
        - Inverse Text: #FFFFFF (on dark backgrounds)
      </text_colors>

      <status_colors>
        - Success/Done: #40916C (fresh green)
        - Warning/Due Soon: #E9C46A (warm amber)
        - Error/Overdue: #BC6C25 (terracotta)
        - Info/In Progress: #2196F3 (clear blue)
        - Neutral/To Do: #8896A6 (gray)
      </status_colors>

      <priority_colors>
        - Highest: #BC6C25 (terracotta)
        - High: #E9C46A (amber)
        - Medium: #40916C (green)
        - Low: #2196F3 (blue)
        - Lowest: #8896A6 (gray)
      </priority_colors>

      <issue_type_colors>
        - Epic: #9B59B6 (purple - visually distinct for epics)
        - Story: #40916C (green - growth, feature)
        - Bug: #BC6C25 (terracotta - attention)
        - Task: #2196F3 (blue - work item)
        - Sub-task: #8896A6 (gray - subordinate)
      </issue_type_colors>

      <dark_theme>
        - Page Background: #1A1F2E
        - Card Background: #242B3D
        - Sidebar Background: #151922
        - Border Color: #3D4556
        - Primary Text: #E8ECF4
        - Secondary Text: #9BA4B5
        - Accent colors stay similar but slightly adjusted for contrast
      </dark_theme>
    </color_palette>

    <typography>
      <font_families>
        - Headers: "Space Grotesk", system-ui, sans-serif
        - Body: "DM Sans", system-ui, sans-serif
        - Monospace: "JetBrains Mono", "SF Mono", monospace
      </font_families>

      <font_sizes>
        - Page title: 24px, font-weight 600
        - Section header: 18px, font-weight 600
        - Card title: 16px, font-weight 500
        - Body text: 14px, font-weight 400
        - Small text: 12px, font-weight 400
        - Label: 11px, font-weight 500, uppercase, letter-spacing 0.5px
      </font_sizes>

      <line_heights>
        - Tight: 1.2 (headers)
        - Normal: 1.5 (body)
        - Relaxed: 1.7 (descriptions, long text)
      </line_heights>
    </typography>

    <spacing>
      - Base unit: 4px
      - Standard spacing: 8px, 12px, 16px, 24px, 32px
      - Card padding: 16px
      - Section gap: 24px
      - Form field gap: 12px
      - Inline element gap: 8px
      - Page margin: 24px
    </spacing>

    <borders_and_shadows>
      <borders>
        - Default border: 1px solid #E5E1DB
        - Focus border: 2px solid #D4A373
        - Error border: 2px solid #BC6C25
        - Border radius (small): 4px (buttons, inputs)
        - Border radius (medium): 8px (cards, dropdowns)
        - Border radius (large): 12px (modals)
      </borders>

      <shadows>
        - Card shadow: 0 1px 3px rgba(0, 0, 0, 0.08)
        - Dropdown shadow: 0 4px 12px rgba(0, 0, 0, 0.12)
        - Modal shadow: 0 8px 24px rgba(0, 0, 0, 0.16)
        - Hover lift: 0 4px 8px rgba(0, 0, 0, 0.1)
      </shadows>
    </borders_and_shadows>

    <component_styling>
      <buttons>
        - Primary: bg #D4A373, text white, hover darken 10%
        - Secondary: bg white, border gray, text dark, hover bg gray-50
        - Ghost: bg transparent, text accent, hover bg accent/10
        - Danger: bg #BC6C25, text white
        - Disabled: opacity 0.5, cursor not-allowed
        - Height: 36px (default), 32px (small), 40px (large)
        - Padding: 12px 16px
        - Border radius: 6px
        - Font weight: 500
        - Transition: all 150ms ease
      </buttons>

      <inputs>
        - Height: 36px (single line)
        - Padding: 8px 12px
        - Border: 1px solid #E5E1DB
        - Border radius: 6px
        - Focus: border #D4A373, ring 2px #D4A373/20
        - Placeholder: color #8896A6
        - Background: white
      </inputs>

      <dropdowns>
        - Trigger: looks like input with chevron icon
        - Menu: white bg, shadow, max-height 300px with scroll
        - Item: padding 8px 12px, hover bg gray-50
        - Selected: checkmark icon, accent text color
        - Search input at top for long lists
        - Border radius: 8px
      </dropdowns>

      <cards>
        - Background: white
        - Border: 1px solid #E5E1DB (subtle)
        - Border radius: 8px
        - Padding: 16px
        - Shadow: card shadow (subtle)
        - Hover: lift shadow (for interactive cards)
      </cards>

      <badges>
        - Height: 20px
        - Padding: 4px 8px
        - Border radius: 10px (pill)
        - Font size: 11px
        - Font weight: 500
        - Priority/status badges use respective colors
        - Label badges use label color at 15% opacity for bg
      </badges>

      <avatars>
        - Sizes: 24px (small), 32px (medium), 40px (large)
        - Border radius: 50% (circle)
        - Border: 2px solid white (for overlap groups)
        - Initials: font-weight 600, uppercase
        - Background: user-assigned color or auto-generated
      </avatars>

      <modals>
        - Backdrop: rgba(0, 0, 0, 0.5)
        - Background: white
        - Border radius: 12px
        - Shadow: modal shadow
        - Padding: 24px
        - Max width: 500px (small), 680px (medium), 900px (large)
        - Animation: fade in + scale from 0.95 (200ms)
      </modals>

      <slide_panels>
        - Width: 680px
        - Background: white
        - Shadow: -4px 0 24px rgba(0, 0, 0, 0.1)
        - Animation: slide in from right (250ms ease-out)
        - Close: slide out (200ms ease-in)
      </slide_panels>
    </component_styling>

    <animations>
      <micro_interactions>
        - Button hover: scale 1.02, shadow increase (150ms)
        - Button click: scale 0.98 (100ms)
        - Card hover: lift effect, shadow increase (200ms)
        - Checkbox check: checkmark draws in (200ms)
        - Dropdown open: fade + slide down (150ms)
        - Toast notification: slide in from top (300ms)
      </micro_interactions>

      <page_transitions>
        - View switching: crossfade (200ms)
        - Panel slide in: translate X from 100% to 0 (250ms ease-out)
        - Modal open: opacity + scale (200ms)
        - Sidebar collapse: width transition (200ms)
      </page_transitions>

      <drag_and_drop>
        - Pick up: scale 1.02, shadow increase, slight rotation (100ms)
        - Dragging: opacity reduced to 0.9
        - Drop target: border highlight, background tint
        - Drop: scale back, position snap (200ms spring)
        - Invalid drop: shake animation (300ms)
      </drag_and_drop>

      <loading_states>
        - Skeleton: shimmer animation on placeholder shapes
        - Spinner: rotating circle (1s infinite)
        - Progress bar: width transition (smooth)
      </loading_states>

      <orchestrated_entrance>
        - Page load: stagger card entrances (50ms delay each)
        - Board columns: slide up with stagger (100ms delay each)
        - Issue cards: fade in with slight upward motion
        - Hero section: title then content (300ms sequence)
      </orchestrated_entrance>
    </animations>

    <icons>
      - Icon library: Lucide React
      - Default size: 20px
      - Small size: 16px
      - Large size: 24px
      - Stroke width: 2px
      - Color: inherit from text or explicit
      - Issue type icons: custom colored circles with type initial or specific icons
        * Epic: lightning bolt
        * Story: bookmark
        * Bug: bug icon
        * Task: checkbox
        * Sub-task: smaller checkbox
    </icons>

    <accessibility>
      - Color contrast: WCAG AA minimum (4.5:1 for text)
      - Focus indicators: visible 2px ring on all interactive elements
      - Keyboard navigation: full app navigable via keyboard
      - Screen reader: ARIA labels on all controls
      - Motion: respect prefers-reduced-motion
      - Font scaling: works up to 200% zoom
    </accessibility>
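
    The 4.5:1 requirement can be checked in a unit test with the WCAG 2 contrast formula. This sketch uses
    hypothetical function names and assumes opaque 6-digit hex colors.

```typescript
// WCAG 2 relative luminance; assumes an opaque color in #RRGGBB form.
function relativeLuminance(hex: string): number {
  const [r, g, b] = [1, 3, 5].map((offset) => {
    const channel = parseInt(hex.slice(offset, offset + 2), 16) / 255;
    // Convert the sRGB channel to linear light.
    return channel <= 0.04045 ? channel / 12.92 : Math.pow((channel + 0.055) / 1.055, 2.4);
  });
  return 0.2126 * r + 0.7152 * g + 0.0722 * b;
}

// Ranges from 1 (same luminance) to 21 (black on white); argument order does not matter.
function contrastRatio(a: string, b: string): number {
  const la = relativeLuminance(a);
  const lb = relativeLuminance(b);
  return (Math.max(la, lb) + 0.05) / (Math.min(la, lb) + 0.05);
}

const meetsAaText = (text: string, background: string): boolean => contrastRatio(text, background) >= 4.5;
```

    By this formula, white and Forest Green (#1B4332) reach about 11:1, while white and Amber (#D4A373) reach
    only about 2.3:1, so amber text on light backgrounds needs review against the AA target.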
  </aesthetic_guidelines>

  <advanced_functionality>
    <bulk_operations>
      - Select multiple issues (checkboxes or Cmd+click)
      - Select all visible
      - Bulk update: assignee, priority, labels, sprint, status
      - Bulk delete with confirmation
      - Clear selection button
      - Selection count indicator
    </bulk_operations>

    <quick_actions>
      - Inline editing: click to edit summary, click away to save
      - Quick status change: dropdown in card/row
      - Quick assign: avatar click to reassign
      - Quick add: + button in column headers
      - Keyboard shortcuts throughout
    </quick_actions>

    <smart_features>
      - Auto-generate issue key from project key + counter
      - Auto-set reporter to current user
      - Auto-focus summary field in create modal
      - Remember last used project in create modal
      - Remember view preferences (sort, filter, group)
      - Recent items in dropdowns
    </smart_features>
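
    Issue keys must stay unique under concurrent creates, which a DynamoDB atomic counter can provide. This
    sketch only builds the update parameters; the PK/SK format and the issueCounter attribute follow the
    spec, and the function names are assumptions.

```typescript
function counterUpdateParams(tableName: string, projectId: string) {
  return {
    TableName: tableName,
    // Single-table key layout for the project item.
    Key: { PK: `PROJ#${projectId}`, SK: "METADATA" },
    // ADD increments atomically and treats a missing attribute as 0.
    UpdateExpression: "ADD issueCounter :one",
    ExpressionAttributeValues: { ":one": 1 },
    // Return the incremented value so no second read is needed.
    ReturnValues: "UPDATED_NEW" as const,
  };
}

function formatIssueKey(projectKey: string, counter: number): string {
  return `${projectKey}-${counter}`;
}
```

    The parameters fit UpdateCommand from @aws-sdk/lib-dynamodb, and the new value comes back in the response's
    Attributes. A create that fails after the increment leaves a gap in the sequence, not a duplicate key.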

    <notifications>
      - Toast notifications for actions (issue created, saved, etc.)
      - Error toasts for failures
      - Undo action toasts (5 second window)
      - No external push notifications (local only)
    </notifications>
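
    One possible undo strategy is a deferred commit: update the UI at once, delay the API call for the length
    of the window, and cancel it on undo. The strategy and all names in this sketch are assumptions.

```typescript
// commit: performs the real mutation; revert: restores the UI (both hypothetical callbacks).
function scheduleWithUndo(commit: () => void, revert: () => void, windowMs = 5000): () => boolean {
  let settled = false;

  const timer = setTimeout(() => {
    settled = true;
    commit();
  }, windowMs);

  // The returned handler reports whether the undo took effect.
  return () => {
    if (settled) return false; // already committed or already undone
    settled = true;
    clearTimeout(timer);
    revert();
    return true;
  };
}
```

    Closing the tab during the window drops the pending commit. Committing immediately and sending an inverse
    mutation on undo avoids that at the cost of a second request.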

    <multi_user_simulation>
      - Create multiple users locally
      - Switch between users (simulates team)
      - Assign issues to different users
      - Filter by assignee
      - Note: All users share same browser storage
    </multi_user_simulation>
  </advanced_functionality>

  <final_integration_test>
    <test_scenario_1>
      <description>First-Time User: Create Project and First Issue</description>
      <steps>
        1. Open Canopy app (fresh state)
        2. See welcome screen with "Create your first project" CTA
        3. Click create project button
        4. Enter project name "My First Project", key "MFP", select color
        5. Save project
        6. Verify redirect to the project board (empty state)
        7. Click "Create issue" or press C
        8. Fill in summary "Set up project structure"
        9. Set type to Task, priority to High
        10. Save issue
        11. Verify issue appears in "To Do" column as MFP-1
        12. Click issue card to open detail panel
        13. Add description with markdown formatting
        14. Verify description saves and displays correctly
      </steps>
    </test_scenario_1>

    <test_scenario_2>
      <description>Sprint Planning Workflow</description>
      <steps>
        1. Create project "Sprint Test" with key "SPR"
        2. Create 5 issues with different story points
        3. Navigate to Backlog view
        4. Verify all issues appear in backlog section
        5. Create new sprint "Sprint 1"
        6. Drag 3 issues into Sprint 1 section
        7. Verify story point total updates
        8. Click "Start Sprint" on Sprint 1
        9. Verify sprint status changes to active
        10. Navigate to Board view
        11. Verify only sprint issues appear on board
        12. Drag issue from "To Do" to "In Progress"
        13. Verify status updates in issue detail
        14. Complete all sprint issues (move them to Done)
        15. Click "Complete Sprint"
        16. Verify sprint completion dialog shows stats
      </steps>
    </test_scenario_2>

    <test_scenario_3>
      <description>Kanban Board Drag and Drop</description>
      <steps>
        1. Open project with active sprint
        2. Navigate to Board view
        3. Verify columns: To Do, In Progress, In Review, Done
        4. Create issue directly from board (+ in column header)
        5. Drag issue from To Do to In Progress
        6. Verify smooth drag animation
        7. Verify status change persists (refresh page)
        8. Set WIP limit of 2 on In Progress column
        9. Add issues to In Progress until it holds three
        10. Verify WIP limit warning appears
        11. Enable swimlanes by Assignee
        12. Verify issues grouped by assignee
        13. Drag issue to different swimlane (assigns to user)
        14. Disable swimlanes, verify flat view
      </steps>
    </test_scenario_3>

    <test_scenario_4>
      <description>Epic and Child Issue Management</description>
      <steps>
        1. Create Epic issue "User Authentication"
        2. Open epic detail panel
        3. Verify "Child issues" section exists
        4. Create Story "Login page UI"
        5. Link story to epic using Epic field
        6. Create Bug "Password reset broken"
        7. Link bug to epic
        8. Return to epic detail
        9. Verify child issues listed with progress
        10. Mark one child issue as Done
        11. Verify epic progress updates (33% if 1 of 3)
        12. Navigate to Roadmap view
        13. Verify epic appears as timeline bar
        14. Set due date on epic
        15. Verify timeline bar reflects dates
      </steps>
    </test_scenario_4>

    <test_scenario_5>
      <description>Search and Filter Functionality</description>
      <steps>
        1. Create 10 issues with varied attributes
        2. Add labels: "frontend", "backend", "urgent"
        3. Assign different priorities
        4. Press Cmd+K to open global search
        5. Type partial issue summary
        6. Verify matching issues appear
        7. Select issue from results
        8. Verify issue detail opens
        9. Navigate to Backlog
        10. Use quick filter to search "frontend"
        11. Verify only labeled issues shown
        12. Open advanced filter
        13. Enter query: priority = High AND labels = "urgent"
        14. Verify correct issues displayed
        15. Save filter as "High Priority Urgent"
        16. Access saved filter from sidebar/dropdown
      </steps>
    </test_scenario_5>

    <test_scenario_6>
      <description>Sub-task Workflow</description>
      <steps>
        1. Create Story "Implement checkout flow"
        2. Open story detail panel
        3. Add sub-task "Design checkout UI"
        4. Add sub-task "Implement payment integration"
        5. Add sub-task "Add order confirmation page"
        6. Verify sub-task progress shows 0/3
        7. Check off first sub-task
        8. Verify progress updates to 1/3
        9. Verify sub-task has its own issue key
        10. Click sub-task to expand inline or open detail
        11. Edit sub-task description
        12. Complete all sub-tasks
        13. Verify progress shows 3/3
        14. Verify parent story remains in its original status
      </steps>
    </test_scenario_6>

    <test_scenario_7>
      <description>Board Column Customization</description>
      <steps>
        1. Navigate to Project Settings > Workflow
        2. Add new column "QA Testing" between In Review and Done
        3. Set WIP limit of 3 on new column
        4. Return to Board view
        5. Verify new column appears
        6. Drag issue into QA Testing column
        7. Verify status updates correctly
        8. Edit column name inline (click header)
        9. Rename to "QA"
        10. Verify name updates
        11. Move the column's issues to Done, then delete the column
        12. Verify column removed from board
      </steps>
    </test_scenario_7>

    <test_scenario_8>
      <description>Comments and Activity Log</description>
      <steps>
        1. Open any issue detail panel
        2. Click Activity tab
        3. Verify creation activity logged
        4. Add comment "Starting work on this"
        5. Verify comment appears with timestamp
        6. Edit comment text
        7. Verify "edited" indicator appears
        8. Change issue status
        9. Verify status change logged in activity
        10. Change assignee
        11. Verify assignee change logged
        12. Add another comment with markdown formatting
        13. Verify markdown renders correctly
        14. Switch to History tab (if separate)
        15. Verify all changes listed chronologically
      </steps>
    </test_scenario_8>

    <test_scenario_9>
      <description>Reports and Dashboard</description>
      <steps>
        1. Complete a full sprint (create, start, complete issues, complete sprint)
        2. Navigate to Reports > Burndown Chart
        3. Select completed sprint
        4. Verify chart shows both the ideal and the actual line
        5. Hover on data points for details
        6. Navigate to Velocity Chart
        7. Verify sprint appears in velocity history
        8. Complete another sprint
        9. Verify velocity chart shows both sprints
        10. Navigate to Sprint Report
        11. Verify completed issues listed
        12. Verify commitment vs completion stats
        13. Navigate to dashboard (home)
        14. Verify recent activity shows sprint completion
      </steps>
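
      To check the chart values by hand, it helps to know how the two lines can be derived. A minimal sketch,
      assuming work is measured in story points, the ideal line falls linearly to zero, and scope does not change
      mid-sprint. All names below are hypothetical.

      ```typescript
      // Hypothetical shapes; the real types should come from @canopy/shared.
      export interface CompletedWork {
        day: number; // sprint day (0 = start) on which the issue reached the Done category
        points: number;
      }
      export interface BurndownPoint {
        day: number;
        ideal: number;
        actual: number;
      }

      // Assumption: committed scope is fixed for the whole sprint.
      export function burndown(committed: number, days: number, done: CompletedWork[]): BurndownPoint[] {
        const series: BurndownPoint[] = [];
        let remaining = committed;
        for (let day = 0; day <= days; day++) {
          for (const work of done) {
            if (work.day === day) remaining -= work.points;
          }
          // Ideal line: straight from `committed` on day 0 to zero on the last day.
          series.push({ day, ideal: (committed * (days - day)) / days, actual: remaining });
        }
        return series;
      }

      // A sprint's velocity is its completed story points; this averages them over past sprints.
      export function averageVelocity(completedPerSprint: number[]): number {
        if (completedPerSprint.length === 0) return 0;
        return completedPerSprint.reduce((sum, p) => sum + p, 0) / completedPerSprint.length;
      }
      ```

      For 20 committed points over 4 days, with 5 points done on day 1 and 8 on day 3, the ideal line is
      20, 15, 10, 5, 0 and the actual line is 20, 15, 15, 7, 7.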
    </test_scenario_9>

    <test_scenario_10>
      <description>Keyboard Navigation</description>
      <steps>
        1. Press ? to open keyboard shortcuts reference
        2. Verify shortcuts modal displays
        3. Press Escape to close
        4. Press C to create issue
        5. Fill in and submit with Cmd+Enter
        6. Press G then B to go to Board
        7. Use arrow keys to navigate cards
        8. Press Enter to open issue detail
        9. Press Escape to close panel
        10. Press M to assign the focused issue to the current user
        11. Press / to focus filter input
        12. Press Cmd+[ to collapse sidebar
        13. Press Cmd+[ again to expand
        14. Verify all shortcuts work correctly
      </steps>
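
      "G then B" is a two-key sequence rather than a chord, so the handler has to remember the first key briefly.
      A minimal sketch of one way to match single keys and sequences; the action names and the 1000ms window are
      assumptions, and modifier shortcuts (Cmd+Enter, Cmd+[) are left out.

      ```typescript
      // Hypothetical action names; sequences are written as space-separated keys.
      const BINDINGS = new Map<string, string>([
        ["?", "showShortcuts"],
        ["c", "createIssue"],
        ["m", "assignToMe"],
        ["/", "focusFilter"],
        ["g b", "goToBoard"],
      ]);

      // Assumption: the second key must arrive within 1000ms of the first.
      export function createKeyMatcher(timeoutMs = 1000) {
        let pending = "";
        let pendingAt = 0;

        // Returns the matched action, or null if nothing should fire for this key.
        return (key: string, now: number): string | null => {
          const prefix = pending !== "" && now - pendingAt <= timeoutMs ? pending + " " : "";
          const sequence = prefix + key.toLowerCase();
          pending = "";

          const action = BINDINGS.get(sequence);
          if (action !== undefined) return action;

          // Remember the sequence if it is the start of a longer binding.
          if (Array.from(BINDINGS.keys()).some((b) => b.startsWith(sequence + " "))) {
            pending = sequence;
            pendingAt = now;
          }
          return null;
        };
      }
      ```

      A `keydown` listener could call the matcher with `event.key` and `Date.now()`, skipping events that come
      from inputs and text areas so that typing "c" in a field does not create an issue.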
    </test_scenario_10>

    <test_scenario_11>
      <description>Data Export and Import</description>
      <steps>
        1. Create project with several issues, sprints, labels
        2. Navigate to Project Settings
        3. Click "Export Project Data"
        4. Verify JSON file downloads
        5. Open JSON and verify data structure
        6. Go to Settings > Data Management
        7. Click "Export All Data"
        8. Verify complete backup downloads
        9. Create new project for import test
        10. Use Import function with previously exported file
        11. Verify data imports correctly
        12. Test Clear All Data function (with confirmation)
        13. Verify app resets to fresh state
        14. Import backup to restore
      </steps>
    </test_scenario_11>

    <test_scenario_12>
      <description>Theme and Preference Persistence</description>
      <steps>
        1. Open User Settings
        2. Switch theme from Light to Dark
        3. Verify UI updates immediately
        4. Refresh page
        5. Verify dark theme persists
        6. Set default project preference
        7. Return to home, refresh
        8. Verify default project auto-loads
        9. Collapse sidebar, refresh
        10. Verify sidebar state persists
        11. Change date format preference
        12. Navigate to issues
        13. Verify dates display in new format
        14. Switch back to Light theme
        15. Verify the entire UI returns to the Light theme
      </steps>
    </test_scenario_12>
  </final_integration_test>

  <success_criteria>
    <functionality>
      - All CRUD operations work: projects, issues, sprints, labels, components
      - Drag and drop works smoothly on board and backlog
      - Sprint management: create, start, complete with proper state transitions
      - Search returns relevant results quickly (under 100ms)
      - Filters execute correctly with JQL-like syntax
      - Data persists correctly in DynamoDB via API
      - Export/import produces valid data and restores correctly
      - Keyboard shortcuts work throughout application
      - No data loss under normal operation
    </functionality>

    <user_experience>
      - Initial page load takes under 2 seconds; repeat loads feel instant
      - Views switch in under 200ms
      - Drag and drop feels smooth and responsive
      - Issue creation is quick and intuitive
      - Navigation is clear and predictable
      - Empty states guide users to next actions
      - Error messages are helpful and actionable
      - Keyboard-only usage is fully supported
      - Mobile/tablet responsive (functional, not primary target)
    </user_experience>

    <technical_quality>
      - Clean, modular React component architecture
      - Efficient DynamoDB queries with proper GSI design
      - No memory leaks during extended use
      - Build output under 500KB gzipped (excluding charts)
      - Proper TypeScript types (if using TypeScript)
      - Consistent error handling
      - Loading states for all async operations
      - Optimistic UI updates where appropriate
    </technical_quality>

    <visual_design>
      - Forest canopy palette consistently applied
      - Typography hierarchy is clear and readable
      - Spacing is consistent (8px grid)
      - Animations are smooth at 60fps
      - Focus states visible for all interactive elements
      - Dark theme is fully polished (not an afterthought)
      - No visual bugs or alignment issues
      - Responsive layout works on different screen sizes
    </visual_design>

    <build>
      - `npm run build` produces clean static output in dist/
      - Output works when served from any static host
      - No CORS issues or external dependencies at runtime
      - Handles browser back/forward navigation correctly
      - SPA routing compatible (single index.html entry point)
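
      With a single index.html, a deep link or refresh on a client-side route has no matching S3 object, so the
      host must fall back to index.html. A minimal CDK sketch of that fallback, assuming a private bucket and an
      aws-cdk-lib version recent enough to include `S3BucketOrigin`; the class name and construct IDs are hypothetical.

      ```typescript
      import { Stack, StackProps } from "aws-cdk-lib";
      import * as cloudfront from "aws-cdk-lib/aws-cloudfront";
      import * as origins from "aws-cdk-lib/aws-cloudfront-origins";
      import * as s3 from "aws-cdk-lib/aws-s3";
      import { Construct } from "constructs";

      // Hypothetical stack name; these resources would live in canopy-stack.ts.
      export class SiteStack extends Stack {
        constructor(scope: Construct, id: string, props?: StackProps) {
          super(scope, id, props);

          // Assumption: the bucket stays private and is read only through CloudFront.
          const bucket = new s3.Bucket(this, "SiteBucket", {
            blockPublicAccess: s3.BlockPublicAccess.BLOCK_ALL,
          });

          new cloudfront.Distribution(this, "SiteDistribution", {
            defaultRootObject: "index.html",
            defaultBehavior: {
              origin: origins.S3BucketOrigin.withOriginAccessControl(bucket),
              viewerProtocolPolicy: cloudfront.ViewerProtocolPolicy.REDIRECT_TO_HTTPS,
            },
            // Serve index.html with a 200 so React Router can resolve the path.
            errorResponses: [403, 404].map((httpStatus) => ({
              httpStatus,
              responseHttpStatus: 200,
              responsePagePath: "/index.html",
            })),
          });
        }
      }
      ```

      Both codes are mapped because S3 answers 403 instead of 404 for a missing key when the caller lacks
      permission to list the bucket.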
    </build>
  </success_criteria>

  <build_output>
    <build_command>npm run build</build_command>
    <output_directory>dist/</output_directory>
    <contents>
      - index.html (entry point)
      - assets/ folder with hashed JS/CSS bundles
      - All assets have content hashes for cache busting
    </contents>
    <note>Deployment is handled separately via CI/CD - agent only builds the app</note>
  </build_output>

  <key_implementation_notes>
    <critical_paths>
      - Shared contract in shared/ is the foundation — write FIRST, never drift
      - Monorepo workspace setup so shared/ resolves correctly
      - DynamoDB single-table design and GSIs — get right before writing handlers
      - Lambda handlers import from @canopy/shared for validation — no duplicate types
      - Frontend API client typed against shared/endpoints.ts — no freestyle types
      - Drag and drop on board is core UX — must be smooth
      - Sprint state transitions — need clear rules
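
      One way to make the sprint rules explicit is a small transition table. A minimal sketch; the status names
      match the shared sprint schema.

      ```typescript
      // Status names match SprintStatus in common.ts; use the enum from @canopy/shared in real code.
      export type SprintStatus = "future" | "active" | "completed";
      export type SprintAction = "start" | "complete";
      export interface Sprint {
        id: string;
        status: SprintStatus;
      }

      // Each action is legal from exactly one status.
      const TRANSITIONS: Record<SprintAction, { from: SprintStatus; to: SprintStatus }> = {
        start: { from: "future", to: "active" },
        complete: { from: "active", to: "completed" },
      };

      // Returns an updated copy of the sprint, or throws if the action is not allowed.
      export function transitionSprint(sprint: Sprint, action: SprintAction): Sprint {
        const rule = TRANSITIONS[action];
        if (sprint.status !== rule.from) {
          throw new Error(`Cannot ${action} a sprint that is ${sprint.status}`);
        }
        return { ...sprint, status: rule.to };
      }
      ```

      In-memory checks alone do not stop two concurrent requests, so the handler would also want a DynamoDB
      `ConditionExpression` on the current status when it writes the change.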
    </critical_paths>

    <recommended_implementation_order>
      CRITICAL: Follow these phases IN ORDER. Do NOT start frontend UI until Phases 1 and 2 are done.

      Phase 0: Monorepo Setup
      1. Root package.json with workspaces: ["shared", "backend", "frontend", "infrastructure", "e2e"]
      2. tsconfig.base.json with strict settings
      3. Scaffold all workspace directories with their package.json files
      4. Verify `npm install` resolves workspace references

      Phase 1: Shared Contract (DO FIRST — no other code before this)
      5. Write all Zod schemas in shared/src/schemas/ (common, project, issue, sprint, board, comment, search)
      6. Write shared/src/schemas/index.ts re-exporting everything
      7. Write shared/src/types.ts with z.infer<> types
      8. Write shared/src/endpoints.ts with the route map
      9. Write shared/src/index.ts re-exporting schemas, types, and endpoints
      10. Verify: `cd shared && npx tsc --noEmit` passes
      11. Commit: "feat: add shared API contract with Zod schemas"

      Phase 2a: Infrastructure (can overlap with 2b)
      12. CDK stack: DynamoDB table (single-table design with GSIs), Lambda, API Gateway HTTP API, S3 bucket, CloudFront
      13. CDK tests: snapshot + fine-grained assertion tests
      14. Verify: `cd infrastructure && npm test && npx cdk synth`
      15. Commit: "feat: add CDK infrastructure stack"

      Phase 2b: Backend
      16. Lambda handler router (index.ts) dispatching to handler modules
      17. DynamoDB client helpers (db.ts)
      18. Project handlers: import CreateProjectSchema from @canopy/shared, validate with .parse()
      19. Issue handlers: CRUD + bulk update, all validated via shared schemas
      20. Sprint handlers: create, start, complete with state machine
      21. Board, comment, search handlers
      22. Verify: all handlers compile, unit tests pass
      23. Commit: "feat: add Lambda handlers with shared schema validation"

      Phase 3: Frontend
      24. API client layer: typed fetch wrapper using endpoints from @canopy/shared
      25. React Query hooks wrapping the API client (useProjects, useIssues, useSprints, etc.)
      26. Basic routing structure (React Router)
      27. Global layout: header, sidebar, main content area
      28. Project CRUD and project selector
      29. Issue CRUD with basic fields
      30. Board view with columns and drag-and-drop
      31. Issue detail panel
      32. Backlog view with drag-and-drop
      33. Sprint management (create, start, complete)
      34. Sprint planning (drag to sprint)
      35. Labels and components management
      36. Epic management and issue linking
      37. Search and filtering (MiniSearch integration)
      38. JQL-like filter parser
      39. Reports: burndown chart, velocity chart
      40. Dashboard home page
      41. Commit after each major feature group

      Phase 4: Integration + Polish
      42. User preferences and theme switching
      43. Export/import functionality
      44. Keyboard shortcuts throughout
      45. Animations and polish
      46. Dark theme completion
      47. Performance optimization
      48. E2E tests against running frontend + API
      49. Final testing and bug fixes
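
      The Phase 2b router and `.parse()` validation can be sketched as follows. This is a minimal sketch, assuming
      API Gateway HTTP API payload format 2.0 with one route per endpoint (so `routeKey` identifies the handler)
      and JSON bodies that are not base64-encoded. `withBody`, `createRouter`, and the error shape are hypothetical.

      ```typescript
      // Assumption: only the payload 2.0 event fields used here are modeled.
      export interface HttpEvent {
        routeKey: string; // for example "POST /projects" (hypothetical route)
        body?: string;
        pathParameters?: Record<string, string | undefined>;
      }
      export interface HttpResult {
        statusCode: number;
        headers: Record<string, string>;
        body: string;
      }
      // Zod schemas satisfy this shape through their parse() method.
      export interface Schema<T> {
        parse(input: unknown): T;
      }
      export type Handler = (event: HttpEvent) => Promise<HttpResult>;

      export const json = (statusCode: number, data: unknown): HttpResult => ({
        statusCode,
        headers: { "content-type": "application/json" },
        body: JSON.stringify(data),
      });

      // Hypothetical helper: malformed JSON or a schema failure becomes a 400.
      export function withBody<T>(
        schema: Schema<T>,
        run: (input: T, event: HttpEvent) => Promise<HttpResult>,
      ): Handler {
        return async (event) => {
          let input: T;
          try {
            input = schema.parse(JSON.parse(event.body ?? "null"));
          } catch (err) {
            return json(400, { error: err instanceof Error ? err.message : "Invalid request" });
          }
          return run(input, event);
        };
      }

      // Hypothetical helper: dispatch on routeKey; unexpected errors become a 500.
      export function createRouter(routes: Record<string, Handler>): Handler {
        return async (event) => {
          const handler = routes[event.routeKey];
          if (!handler) return json(404, { error: "Not found" });
          try {
            return await handler(event);
          } catch (err) {
            console.error(err);
            return json(500, { error: "Internal error" });
          }
        };
      }
      ```

      index.ts could then export something like
      `createRouter({ "POST /projects": withBody(CreateProjectSchema, createProject) })`, where the route and
      `createProject` are placeholders, so the handler's input type is inferred from the shared schema.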
    </recommended_implementation_order>

    <monorepo_structure>
      The generated-app/ directory MUST be structured as a monorepo with npm workspaces.
      The shared/ package is written FIRST (Phase 1) and both frontend/ and backend/ depend on it.

      ```
      generated-app/
      ├── package.json                # Workspace root: { "workspaces": ["shared", "backend", "frontend", "infrastructure", "e2e"] }
      ├── tsconfig.base.json          # Shared TS config (strict, ES2022)
      ├── shared/                     # Phase 1: API contract (write FIRST)
      │   ├── package.json            # { "name": "@canopy/shared", dependencies: { "zod": "..." } }
      │   ├── tsconfig.json           # extends ../tsconfig.base.json
      │   └── src/
      │       ├── schemas/
      │       │   ├── common.ts       # Enums, pagination, error schemas
      │       │   ├── project.ts      # Project CRUD schemas
      │       │   ├── issue.ts        # Issue CRUD schemas
      │       │   ├── sprint.ts       # Sprint CRUD schemas
      │       │   ├── board.ts        # Board schemas
      │       │   ├── comment.ts      # Comment schemas
      │       │   ├── search.ts       # Search schemas
      │       │   └── index.ts        # Re-exports all schemas
      │       ├── types.ts            # z.infer<> types — NEVER manually written
      │       ├── endpoints.ts        # Route map with typed request/response
      │       └── index.ts            # Re-exports everything
      ├── backend/                    # Phase 2b: Lambda handlers
      │   ├── package.json            # dependencies: { "@canopy/shared": "workspace:*" }
      │   ├── tsconfig.json
      │   └── src/
      │       ├── handlers/
      │       │   ├── projects.ts     # Imports schemas from @canopy/shared for validation
      │       │   ├── issues.ts
      │       │   ├── sprints.ts
      │       │   ├── boards.ts
      │       │   ├── comments.ts
      │       │   └── search.ts
      │       ├── lib/
      │       │   └── db.ts           # DynamoDB client + table helpers
      │       └── index.ts            # Lambda entry point (router)
      ├── frontend/                   # Phase 3: React/Vite app
      │   ├── package.json            # dependencies: { "@canopy/shared": "workspace:*" }
      │   ├── tsconfig.json
      │   ├── vite.config.ts
      │   └── src/
      │       ├── api/
      │       │   └── client.ts       # Typed fetch wrapper using endpoints from @canopy/shared
      │       ├── hooks/              # React Query hooks wrapping API client
      │       ├── components/         # UI components consuming typed hooks
      │       └── ...
      ├── infrastructure/             # Phase 2a: CDK stack
      │   ├── package.json
      │   ├── tsconfig.json
      │   ├── cdk.json
      │   ├── jest.config.js
      │   ├── lib/
      │   │   └── canopy-stack.ts     # API GW + Lambda + DynamoDB + S3/CF
      │   ├── test/
      │   │   └── canopy-stack.test.ts
      │   └── bin/
      │       └── canopy.ts           # CDK app entry point
      ├── e2e/                        # Phase 4: End-to-end tests
      │   ├── package.json            # Required because e2e is listed as a workspace
      │   ├── tests/
      │   │   ├── api.spec.ts
      │   │   └── app.spec.ts
      │   └── playwright.config.ts
      ├── claude-progress.txt
      └── tests.json
      ```

      IMPORTANT: The root package.json must define workspaces so that `@canopy/shared` resolves
      correctly when imported by frontend/ and backend/. Example:
      ```json
      {
        "name": "canopy",
        "private": true,
        "workspaces": ["shared", "backend", "frontend", "infrastructure", "e2e"]
      }
      ```
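
      To show how shared/src/endpoints.ts and frontend/src/api/client.ts fit together, here is a minimal sketch of
      a typed fetch wrapper. The `Endpoint` shape, the `:param` path syntax, and `createClient` are assumptions;
      the real route map may differ.

      ```typescript
      // Zod schemas satisfy this shape through their parse() method.
      export interface Schema<T> {
        parse(input: unknown): T;
      }
      // Hypothetical shape of one entry in the shared route map.
      export interface Endpoint<Req, Res> {
        method: "GET" | "POST" | "PUT" | "PATCH" | "DELETE";
        path: string; // assumption: placeholders are written as :param
        request?: Schema<Req>;
        response: Schema<Res>;
      }
      // The subset of fetch() used here, injected so tests can supply a stub.
      export type FetchLike = (
        url: string,
        init: { method: string; headers: Record<string, string>; body?: string },
      ) => Promise<{ ok: boolean; status: number; json(): Promise<unknown> }>;

      export function createClient(baseUrl: string, fetchFn: FetchLike) {
        return async function call<Req, Res>(
          endpoint: Endpoint<Req, Res>,
          args: { params?: Record<string, string>; body?: Req } = {},
        ): Promise<Res> {
          // Fill :param placeholders and fail early if one is missing.
          const path = endpoint.path.replace(/:(\w+)/g, (_match, key: string) => {
            const value = args.params?.[key];
            if (value === undefined) throw new Error(`Missing path parameter: ${key}`);
            return encodeURIComponent(value);
          });
          const body = endpoint.request ? JSON.stringify(endpoint.request.parse(args.body)) : undefined;

          const res = await fetchFn(baseUrl + path, {
            method: endpoint.method,
            headers: { "content-type": "application/json" },
            body,
          });
          if (!res.ok) throw new Error(`${endpoint.method} ${path} failed with ${res.status}`);
          // Assumption: every successful response has a JSON body.
          return endpoint.response.parse(await res.json());
        };
      }
      ```

      The frontend could create it once with `createClient(import.meta.env.VITE_API_URL, fetch)`. Parsing the
      response also catches drift at runtime, for example when an older backend is still deployed.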
    </monorepo_structure>

    <filter_query_parsing>
      - Split the query string into tokens (fields, operators, values, keywords, parentheses)
      - Parse the tokens into an AST (Abstract Syntax Tree)
      - Evaluate the AST against issue objects
      - Handle field comparisons, AND/OR/NOT, and parentheses
      - Parse both relative dates (-7d, today) and absolute dates
      - Either use a parsing library or write a simple recursive descent parser
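
      A minimal recursive descent sketch of these steps. Assumptions: NOT binds tighter than AND, which binds
      tighter than OR; `=` on an array field such as labels means "contains"; date fields hold UTC `YYYY-MM-DD`
      strings. All names are hypothetical.

      ```typescript
      // Hypothetical issue shape: a flat record of filterable fields.
      export type Issue = Record<string, string | number | string[] | undefined>;
      const OPS = ["=", "!=", ">", ">=", "<", "<="];
      export type Ast =
        | { kind: "and" | "or"; left: Ast; right: Ast }
        | { kind: "not"; expr: Ast }
        | { kind: "cmp"; field: string; op: string; value: string };

      // Tokens: quoted strings (quotes kept), operators, parentheses, bare words.
      function tokenize(query: string): string[] {
        const pattern = /\s*("[^"]*"|!=|>=|<=|[=<>()]|[^\s=!<>()"]+)/y;
        const input = query.trim();
        const tokens: string[] = [];
        while (pattern.lastIndex < input.length) {
          const at = pattern.lastIndex;
          const match = pattern.exec(input);
          if (!match) throw new Error(`Unexpected input at position ${at}`);
          tokens.push(match[1]);
        }
        return tokens;
      }

      export function parseFilter(query: string): Ast {
        const tokens = tokenize(query);
        let pos = 0;
        const accept = (word: string): boolean => {
          if (tokens[pos]?.toUpperCase() !== word) return false;
          pos++;
          return true;
        };
        const next = (): string => {
          if (pos >= tokens.length) throw new Error("Unexpected end of query");
          return tokens[pos++];
        };
        // Assumed precedence, lowest first: OR, AND, then NOT / parentheses / comparison.
        function orExpr(): Ast {
          let left = andExpr();
          while (accept("OR")) left = { kind: "or", left, right: andExpr() };
          return left;
        }
        function andExpr(): Ast {
          let left = unary();
          while (accept("AND")) left = { kind: "and", left, right: unary() };
          return left;
        }
        function unary(): Ast {
          if (accept("NOT")) return { kind: "not", expr: unary() };
          if (accept("(")) {
            const inner = orExpr();
            if (!accept(")")) throw new Error("Missing closing parenthesis");
            return inner;
          }
          const field = next();
          const op = next();
          if (!OPS.includes(op)) throw new Error(`Unknown operator: ${op}`);
          const raw = next();
          return { kind: "cmp", field, op, value: raw.startsWith('"') ? raw.slice(1, -1) : raw };
        }
        const ast = orExpr();
        if (pos < tokens.length) throw new Error(`Unexpected token: ${tokens[pos]}`);
        return ast;
      }

      // Turns "today" and "-7d" into YYYY-MM-DD (UTC assumed); other values pass through.
      function resolveValue(value: string, now: Date): string {
        const relative = /^([+-]\d+)d$/.exec(value);
        if (!relative && value.toLowerCase() !== "today") return value;
        const days = relative ? Number(relative[1]) : 0;
        return new Date(now.getTime() + days * 86400000).toISOString().slice(0, 10);
      }

      export function evaluate(ast: Ast, issue: Issue, now: Date = new Date()): boolean {
        switch (ast.kind) {
          case "and": return evaluate(ast.left, issue, now) && evaluate(ast.right, issue, now);
          case "or": return evaluate(ast.left, issue, now) || evaluate(ast.right, issue, now);
          case "not": return !evaluate(ast.expr, issue, now);
          case "cmp": {
            const { field, op } = ast;
            const actual = issue[field];
            const expected = resolveValue(ast.value, now);
            const values: (string | number)[] =
              actual === undefined ? [] : Array.isArray(actual) ? actual : [actual];
            // Case-insensitive equality; for arrays this means "contains".
            const equal = values.some((v) => String(v).toLowerCase() === expected.toLowerCase());
            if (op === "=") return equal;
            if (op === "!=") return !equal;
            return values.some((v) => {
              // Numbers compare numerically; strings (including ISO dates) compare lexically.
              const d = typeof v === "number" ? v - Number(expected) : v < expected ? -1 : v > expected ? 1 : 0;
              return op === ">" ? d > 0 : op === ">=" ? d >= 0 : op === "<" ? d < 0 : d <= 0;
            });
          }
        }
      }
      ```

      Parse once, then filter: `const ast = parseFilter('priority = High AND labels = "urgent"')` followed by
      `issues.filter((i) => evaluate(ast, i))`. Ordered comparisons on priority would need a rank table, since
      this sketch compares those strings lexically.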
    </filter_query_parsing>

    <performance_considerations>
      - Use React Query for caching, background refetching, and optimistic updates
      - Paginate large lists if needed (board unlikely to need it)
      - Virtualize very long backlogs (react-window if >100 items)
      - Debounce search input (200ms)
      - Memoize expensive calculations (sprint velocity)
      - Lazy load heavy components (charts)
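
      For the search input, a trailing-edge debounce runs the query only after typing pauses for 200ms. A minimal
      framework-free sketch; `debounce` and its `cancel` method are hypothetical helpers, not a library API.

      ```typescript
      // Hypothetical helper: calls fn once, waitMs after the most recent invocation.
      export function debounce<A extends unknown[]>(fn: (...args: A) => void, waitMs: number) {
        let timer: ReturnType<typeof setTimeout> | undefined;

        const debounced = (...args: A): void => {
          clearTimeout(timer); // drop the previously scheduled call
          timer = setTimeout(() => fn(...args), waitMs);
        };
        // Lets a component discard a pending call when it unmounts.
        debounced.cancel = (): void => clearTimeout(timer);
        return debounced;
      }
      ```

      In React, the debounced function should be created once (for example with `useMemo`) and cancelled in an
      effect cleanup; recreating it on every render would give each keystroke its own timer.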
    </performance_considerations>

    <testing_strategy>
      - Unit tests: filter parser, date utilities, calculations
      - Component tests: key UI components with Testing Library
      - Integration tests: full workflows with Cypress or Playwright
      - Manual testing: each integration test scenario
      - Cross-browser: Chrome, Firefox, Safari, Edge
      - API integration: test data persistence via Lambda/DynamoDB
    </testing_strategy>

    <playwright_dev_server_requirement>
      CRITICAL: Before taking any Playwright screenshots:
      1. Start the dev server: `pnpm dev &` (runs in background)
      2. Wait for Vite to be ready - look for "VITE ready" or "Local: http://localhost:6174"
      3. Only THEN use Playwright to take screenshots of http://localhost:6174
      4. If Playwright fails to connect, check that the dev server is actually running

      The dev server MUST be running before Playwright can screenshot the app.
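
      Vite's default port is 5173, so port 6174 has to be set explicitly. A minimal frontend/vite.config.ts
      sketch, assuming `@vitejs/plugin-react` is the React plugin in use:

      ```typescript
      import { defineConfig } from "vite";
      import react from "@vitejs/plugin-react"; // assumption: this React plugin is used
      import tailwindcss from "@tailwindcss/vite";

      export default defineConfig({
        plugins: [react(), tailwindcss()],
        server: {
          port: 6174,
          // Exit if 6174 is taken instead of moving to another port,
          // which would leave Playwright pointing at the wrong URL.
          strictPort: true,
        },
      });
      ```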
    </playwright_dev_server_requirement>

    <playwright_usage>
      Use Playwright CLI for browser automation and screenshots:

      1. Take screenshots: `mkdir -p screenshots/issue-$ISSUE_NUMBER && npx playwright screenshot http://localhost:6174 screenshots/issue-$ISSUE_NUMBER/<name>-<hash>.png`
      2. Read the screenshot file to view it: use the Read tool on the .png file
      3. For different viewports: `mkdir -p screenshots/issue-$ISSUE_NUMBER && npx playwright screenshot --viewport-size="1280,900" http://localhost:6174 screenshots/issue-$ISSUE_NUMBER/<name>-<hash>.png`
      4. For full-page screenshots: `mkdir -p screenshots/issue-$ISSUE_NUMBER && npx playwright screenshot --full-page http://localhost:6174 screenshots/issue-$ISSUE_NUMBER/<name>-<hash>.png`

      Screenshot naming:
      - Use descriptive kebab-case names that describe what the screenshot shows
      - Add a short unique suffix as `<hash>` (for example `$(date +%s | tail -c 7)`, the last six digits of the Unix timestamp)
      - Screenshots are organized by issue: `screenshots/issue-$ISSUE_NUMBER/<name>-<hash>.png`
      - Examples: `screenshots/issue-87/homepage-initial-a1b2c3.png`, `screenshots/issue-87/counter-test-d4e5f6.png`
    </playwright_usage>
  </key_implementation_notes>

  <issue_type_definitions>
    <epic>
      - Large body of work spanning multiple sprints
      - Contains child issues (stories, tasks, bugs)
      - Has progress calculated from children
      - Displayed on Roadmap timeline
      - Can have due dates that position it on the timeline
      - Color-coded for visual identification
    </epic>

    <story>
      - User-facing feature or requirement
      - "As a user, I want X so that Y"
      - Can have sub-tasks
      - Estimated in story points
      - Links to parent epic
    </story>

    <task>
      - Technical work item
      - Development, infrastructure, etc.
      - Can have sub-tasks
      - Estimated in story points or time
      - Links to parent epic
    </task>

    <bug>
      - Defect or issue to fix
      - Often urgent/high priority
      - Can have sub-tasks
      - Links to parent epic
      - Red/terracotta color for visibility
    </bug>

    <subtask>
      - Breakdown of parent issue
      - Simple checkbox-style completion
      - Linked to parent (story, task, or bug)
      - No sub-tasks of sub-tasks
      - Contributes to parent progress
    </subtask>
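
    The parent rules and child-based progress above can be sketched as follows. Assumptions: stories, tasks, and
    bugs may exist without an epic; progress counts children rather than story points; helper names are hypothetical.

    ```typescript
    // Values match the IssueType enum in shared/src/schemas/common.ts.
    export type IssueType = "Epic" | "Story" | "Task" | "Bug" | "Sub-task";

    // Which issue types each type may be nested under.
    const ALLOWED_PARENTS: Record<IssueType, IssueType[]> = {
      Epic: [],
      Story: ["Epic"],
      Task: ["Epic"],
      Bug: ["Epic"],
      "Sub-task": ["Story", "Task", "Bug"], // no sub-tasks of sub-tasks
    };

    export function isValidParent(child: IssueType, parent: IssueType | null): boolean {
      // Assumption: only sub-tasks require a parent.
      if (parent === null) return child !== "Sub-task";
      return ALLOWED_PARENTS[child].includes(parent);
    }

    // Assumption: progress is a count of finished children, shown as "done/total".
    export function childProgress(children: { done: boolean }[]): string {
      const finished = children.filter((c) => c.done).length;
      return `${finished}/${children.length}`;
    }
    ```

    Because progress is derived from the children on read, checking off a sub-task never has to change the
    parent's status.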
  </issue_type_definitions>

  <workflow_states>
    <status_categories>
      - To Do: work has not started
      - In Progress: work is actively being done
      - Done: work is complete
    </status_categories>

    <default_statuses>
      - To Do (category: To Do)
      - In Progress (category: In Progress)
      - In Review (category: In Progress)
      - Done (category: Done)
    </default_statuses>

    <transitions>
      - By default, any status can transition to any other
      - Issues whose status is in the Done category are considered resolved
      - Sprint completion counts an issue as finished only if its status is in the Done category
      - Reports calculate from status categories, not status names
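
      Working from categories keeps this logic stable when a project adds or renames columns. A minimal sketch of
      splitting a sprint's issues at completion; the function name is hypothetical.

      ```typescript
      // Category keys for To Do, In Progress, and Done, matching StatusCategory in common.ts.
      export type StatusCategory = "todo" | "in_progress" | "done";

      // The default statuses; a project's custom columns would extend this map.
      export const DEFAULT_STATUSES: Record<string, StatusCategory> = {
        "To Do": "todo",
        "In Progress": "in_progress",
        "In Review": "in_progress",
        Done: "done",
      };

      export function splitAtCompletion<T extends { status: string }>(
        issues: T[],
        statuses: Record<string, StatusCategory> = DEFAULT_STATUSES,
      ): { completed: T[]; incomplete: T[] } {
        const completed: T[] = [];
        const incomplete: T[] = [];
        for (const issue of issues) {
          // Assumption: an unknown status is treated as not done.
          (statuses[issue.status] === "done" ? completed : incomplete).push(issue);
        }
        return { completed, incomplete };
      }
      ```

      A custom "QA" column mapped to the In Progress category would land in `incomplete` with no code change.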
    </transitions>
  </workflow_states>

  <sample_data>
    <for_development>
      Create a seed data function that generates:
      - 1-2 sample projects
      - 3-5 users (for assignee dropdown)
      - 10-15 issues per project with varied attributes
      - 2-3 sprints (past, current, future)
      - Several labels and components
      - Some epics with linked child issues
      - Activity log entries
      This helps during development and for demos.
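
      A minimal sketch of a seed function for one project. It cycles through fixed lists instead of using random
      values so screenshots and tests stay repeatable. Field names and sample values are
      placeholders; real seed objects should pass the shared schemas.

      ```typescript
      // Placeholder sample values.
      const USERS = ["user-1", "user-2", "user-3"];
      const LABELS = ["frontend", "backend", "urgent"];
      const COMPONENTS = ["api", "web"];
      const TYPES = ["Story", "Task", "Bug"];
      const STATUSES = ["To Do", "In Progress", "In Review", "Done"];

      export function seedProject(key: string, issueCount = 12) {
        // Past, current, and future sprints.
        const sprints = ["completed", "active", "future"].map((status, i) => ({
          id: `${key}-S${i + 1}`,
          status,
        }));

        const issues = Array.from({ length: issueCount }, (_, i) => {
          const isEpic = i < 2; // the first two issues are epics
          const sprint = isEpic ? null : sprints[i % sprints.length];
          // Keep status consistent with the sprint: past work is Done, future work is To Do.
          let status = STATUSES[i % STATUSES.length];
          if (sprint?.status === "completed") status = "Done";
          if (sprint?.status === "future") status = "To Do";
          return {
            key: `${key}-${i + 1}`,
            type: isEpic ? "Epic" : TYPES[Math.floor(i / 2) % TYPES.length],
            status,
            sprintId: sprint ? sprint.id : null,
            parentKey: isEpic ? null : `${key}-${(i % 2) + 1}`, // alternate between the two epics
            assignee: USERS[Math.floor(i / 3) % USERS.length],
            labels: [LABELS[i % LABELS.length]],
            component: COMPONENTS[i % COMPONENTS.length],
          };
        });

        // One "created" activity entry per issue.
        const activity = issues.map((issue) => ({ issueKey: issue.key, action: "created" }));
        return { project: { key }, users: USERS, labels: LABELS, components: COMPONENTS, sprints, issues, activity };
      }
      ```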
    </for_development>
  </sample_data>

  <design_references>
    - JIRA's information density and workflows (functional inspiration)
    - Linear's clean, modern aesthetic (visual inspiration)
    - Notion's keyboard-first approach (interaction inspiration)
    - Forest/nature color palettes (color inspiration)
    - GitHub Projects' simplicity (complexity management)
    - Figma's collaboration feel (team features)
    - Avoiding: purple gradients, generic rounded everything, "AI app" look
  </design_references>

</project_specification>
